Code execution: Claude runs the code it writes

Lesson 5 · 8 min

Code execution lets Claude write Python, run it on Anthropic's side, and answer from what it prints.

The demo in this video was recorded in September 2026. It ran on Claude Sonnet 5 (claude-sonnet-5). Results may differ on newer models.

Some questions need math across many files. That's a job for code.

Take Meridian, a fictional engineering consultancy. It has 12 CSV files, one for each pump station, and each file holds a year of flow readings. Meridian wants to know whether any station ever went over its design capacity, and if so, when.

Code execution is how Claude does that job. Claude gets a container where it can run the Python it writes and answer from what the code prints.
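
To make the job concrete, here is a minimal sketch of the kind of check Claude might write for one station's file. Claude writes its own code for each request, so this is not the code from the demo. The function name, the timestamp and flow_lps columns, the 500 L/s capacity, and the sample readings are all made up for illustration.

```python
import csv
import io


def readings_over_capacity(csv_file, capacity_lps):
    """Hypothetical helper: return (timestamp, flow) for each reading above capacity."""
    over = []
    for row in csv.DictReader(csv_file):
        # Assumed column names: "timestamp" and "flow_lps" (liters per second).
        flow = float(row["flow_lps"])
        if flow > capacity_lps:
            over.append((row["timestamp"], flow))
    return over


# Made-up readings and a made-up capacity, standing in for a real station file.
sample = io.StringIO(
    "timestamp,flow_lps\n"
    "2025-01-01,410.0\n"
    "2025-01-02,520.5\n"
    "2025-01-03,500.0\n"
)
result = readings_over_capacity(sample, 500.0)
print(result)  # [('2025-01-02', 520.5)]
```

The print call matters, because Claude answers from what the code prints.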

Add the tool to your request

Code execution is a server tool, which means it runs on Anthropic's infrastructure. You write no handler for it, and your code sends back no tool_result.

Adding code execution takes one entry in your tools list. The date at the end of the entry's type is the tool's version, and Meridian uses code_execution_20260120. The current versions are listed in the Tool reference, so copy the type value from there.

Meridian keeps the list in a constant named TOOLS, and its request passes it as tools=TOOLS:

```python
TOOLS = [{"type": "code_execution_20260120", "name": "code_execution"}]
```
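
Here is a minimal sketch of where TOOLS sits among the other request parameters. The build_request helper is hypothetical, and the max_tokens value of 4096 is an assumption.

```python
TOOLS = [{"type": "code_execution_20260120", "name": "code_execution"}]


def build_request(question):
    """Hypothetical helper: collect the keyword arguments for one request."""
    return {
        "model": "claude-sonnet-5",
        "max_tokens": 4096,  # Assumed value; size it for your own task.
        "tools": TOOLS,  # The one entry that turns on code execution.
        "messages": [{"role": "user", "content": question}],
    }


request = build_request("What is the mean of 3, 5, and 10?")
print(request["tools"][0]["name"])  # code_execution
```

With the Anthropic Python SDK, you would pass these arguments as client.messages.create(**request).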

As of October 2026, code execution runs on the Claude API, Claude Platform on AWS, the Claude models on Google Cloud that Anthropic manages, and Microsoft Foundry deployments hosted on Anthropic.

Put your files in the container

Claude's code runs in a container on Anthropic's side. Your files are still on your machine, so the container doesn't have them yet. Meridian's program gets them into the container in two steps:

  1. Upload each file with the Files API, which gives you back a file ID.
  2. Put that file ID in your message, in a container_upload block.

Meridian's program adds one container_upload block for each file, in the same message as its question. The files are then loaded into the container, where Claude's code can open them.
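
The two steps can be sketched as two small functions. Both function names and the file IDs are hypothetical. The Python SDK exposes the Files API as client.files.upload, and the block's ID field is named file_id.

```python
def upload_files(client, paths):
    """Step 1 (hypothetical helper): upload each file and collect its file ID."""
    # The Files API is reached through client.files.upload.
    return [client.files.upload(file=path).id for path in paths]


def build_user_message(question, file_ids):
    """Step 2 (hypothetical helper): one text block, then one block per file."""
    content = [{"type": "text", "text": question}]
    for file_id in file_ids:
        # The ID goes in a field named "file_id".
        content.append({"type": "container_upload", "file_id": file_id})
    return {"role": "user", "content": content}


# Placeholder IDs stand in for the values upload_files would return.
message = build_user_message("Any station over capacity?", ["file_a", "file_b"])
print(len(message["content"]))  # 3
```

With all 12 files, the message would hold 13 blocks: the question plus 12 container_upload blocks.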

Read Claude's answer

Your code sends one request and usually gets back the finished answer.

The API can pause a long-running turn and return a stop_reason of pause_turn. When it does, send the response's content back as an assistant message, with the same tools, and Claude continues.
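
One way to handle this is a short loop, sketched here. The run_until_done name, the max_requests cap, and the max_tokens value are assumptions. The create argument stands for whichever SDK method sends your request, such as client.messages.create.

```python
def run_until_done(create, messages, tools, max_requests=10):
    """Hypothetical helper: resend a paused turn until Claude finishes it."""
    messages = list(messages)  # Copy, so the caller's list is left unchanged.
    for _ in range(max_requests):  # Assumed cap, to avoid looping forever.
        response = create(
            model="claude-sonnet-5",
            max_tokens=4096,  # Assumed value.
            tools=tools,  # The same tools on every request.
            messages=messages,
        )
        if response.stop_reason != "pause_turn":
            return response
        # Paused: send the content back as an assistant message to continue.
        messages.append({"role": "assistant", "content": response.content})
    raise RuntimeError("The turn was still paused after max_requests requests.")
```

When the first response is already finished, the loop runs once and returns it.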

Claude's answer for Meridian is that Station 7 went over its design capacity of 600 L/s twice, in April and May 2025. In the response's content, the answer text comes after the commands Claude ran.
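
Because the answer comes last, one way to read it is to keep only the text blocks that follow the final non-text block. This sketch assumes each content block has a type attribute and each text block has a text attribute. The final_answer name and the sample blocks, including their type names, are illustrative.

```python
from types import SimpleNamespace


def final_answer(content):
    """Hypothetical helper: join the text that follows the last non-text block."""
    answer = []
    for block in content:
        if block.type == "text":
            answer.append(block.text)
        else:
            # A command or its result: discard any text that came before it.
            answer = []
    return "".join(answer)


# Stand-ins for response.content; the non-text type names are assumptions.
sample_content = [
    SimpleNamespace(type="text", text="I'll check the files."),
    SimpleNamespace(type="server_tool_use"),
    SimpleNamespace(type="bash_code_execution_tool_result"),
    SimpleNamespace(type="text", text="Here is the answer."),
]
print(final_answer(sample_content))  # Here is the answer.
```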

Put the program together

Meridian's program adds the tool, puts the files in the container, and reads the answer. In the program, paths holds the 12 CSV files as pathlib.Path objects, and QUESTION holds Meridian's question.
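
Here is a minimal sketch of a program with that shape, not Meridian's exact code. The ask function, the flow_data folder, the wording of QUESTION, the max_tokens value, and the request cap are hypothetical.

```python
from pathlib import Path

TOOLS = [{"type": "code_execution_20260120", "name": "code_execution"}]
# Hypothetical wording and folder name.
QUESTION = "Did any station ever go over its design capacity? If so, when?"
paths = sorted(Path("flow_data").glob("*.csv"))


def ask(client, paths, question, max_requests=10):
    """Hypothetical helper: upload the files, run the turn, return the answer."""
    # Put the files in the container: one container_upload block per file.
    content = [{"type": "text", "text": question}]
    for path in paths:
        uploaded = client.files.upload(file=path)
        content.append({"type": "container_upload", "file_id": uploaded.id})
    messages = [{"role": "user", "content": content}]
    container_id = None

    for _ in range(max_requests):  # Assumed cap on continuations.
        response = client.messages.create(
            model="claude-sonnet-5",
            max_tokens=4096,  # Assumed value.
            tools=TOOLS,
            messages=messages,
            container=container_id,
        )
        if response.stop_reason != "pause_turn":
            break
        # Paused: send the content back so Claude continues the same turn.
        messages.append({"role": "assistant", "content": response.content})
        # Send the container ID back so its files are kept.
        if response.container:
            container_id = response.container.id
    else:
        raise RuntimeError("The turn was still paused after max_requests requests.")

    # Keep only the text that follows the last command or command result.
    answer = []
    for block in response.content:
        if block.type == "text":
            answer.append(block.text)
        else:
            answer = []
    return "".join(answer)
```

To run it, install the anthropic package, set your API key, import anthropic, and call print(ask(anthropic.Anthropic(), paths, QUESTION)).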

Key takeaways

  • Code execution is a server tool. You add one entry to tools, and Claude's code runs in a container on Anthropic's side.
  • You upload each file with the Files API, then put its file ID in a container_upload block.