Computer use: Automate desktop software with no API

Lesson 7 · 9 min

Most companies have at least one app with no API at all. The tools from the earlier lessons can't reach it, because there's nothing for them to call.

Meridian, a fictional engineering consultancy, has one of these apps. It's an old drawing manager called PlotDesk, also fictional. Every Friday, one person spends the day clicking through the same screens to export PDF plot sets. PlotDesk has no API and no command line. It has only windows and buttons.

Computer use lets Claude operate PlotDesk through those windows and buttons, just as a person would, by looking at screenshots and deciding what to click and which text to type.

Meridian wants Claude to export today's PDF plot set for project MEG-2026-0142.

See who carries out each action

Through the API, Claude never connects to the desktop. All it produces is a response with tool calls in it. Your program, the Python code that calls the Messages API, carries out each action on the desktop and sends back the result.

Here's the loop. Claude asks for a screenshot. Your program takes one and sends it back as an image. Claude looks at it and sends the next action, such as a click at given coordinates or some text to type. Your program carries out the action, and the loop repeats until the task is done. It's the tool loop you already have, except that some of the results are screenshots.
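
A minimal sketch of that loop shows who does what. ToolCall, ask_model, carry_out, the step limit, and the click coordinates are all hypothetical. Scripted replies stand in for Claude, so no API call is made.

```python
from dataclasses import dataclass, field


@dataclass
class ToolCall:
    """Hypothetical stand-in for one tool call in Claude's response."""
    action: str
    input: dict = field(default_factory=dict)


def run_loop(ask_model, carry_out, prompt, max_steps=20):
    """Alternate between asking for actions and carrying them out."""
    history = [("user", prompt)]
    for _ in range(max_steps):
        calls = ask_model(history)  # assumption: returns a list of ToolCall
        if not calls:  # a reply with no tool call ends the task
            return history
        for call in calls:
            history.append(("call", call))
            # Your program, not the model, touches the desktop.
            history.append(("result", carry_out(call)))
    raise RuntimeError("step limit reached")


def fake_desktop(call):
    """Hypothetical desktop: screenshots return image bytes, the rest return text."""
    return b"<png bytes>" if call.action == "screenshot" else "ok"


# Scripted replies: a screenshot, a click at made-up coordinates, then done.
script = iter([
    [ToolCall("screenshot")],
    [ToolCall("left_click", {"coordinate": [120, 80]})],
    [],
])
history = run_loop(lambda h: next(script), fake_desktop, "Export the plot set.")
```

The model side only ever reads history and returns requests. Every effect on the desktop goes through carry_out.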

Meridian's whole export took seven actions.

  Claude's action   What happened
  ---------------   -------------
  screenshot        Claude finds the PlotDesk window
  left_click        On the Project number field
  type              MEG-2026-0142
  left_click        On Open
  screenshot        PlotDesk shows the project: Pump Station Replacement, 22 sheets
  left_click        On Export PDF
  screenshot        The status bar reads "Exported MEG-2026-0142_plots.pdf"

Run the desktop in a dedicated container

Claude acts on whatever is on the screen. Text in a web page or an image can override your instructions or lead Claude into mistakes. To limit how much harm one wrong action can do, give the desktop a dedicated container or virtual machine that holds only what the task needs. Set it up this way:

  • Each session gets a dedicated container.
  • The container holds no credentials and no directories mounted from the host.
  • The container can reach only the network hosts the task uses.

Your program and your API key stay outside the container.
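
One way to apply these rules, assuming Docker, is to build a fresh docker run command for each session. The image name, network name, and VNC port are hypothetical. The sketch assumes you've already limited that network to the hosts the task uses, for example with firewall rules, because docker run doesn't do that for you.

```python
import uuid


def desktop_command(image, network, vnc_port=5900):
    """Build a docker run command for one session's desktop container."""
    name = f"desktop-{uuid.uuid4().hex[:8]}"  # a new container per session
    # No --volume or --env flags: no host directories, no credentials.
    return [
        "docker", "run",
        "--rm",  # remove the container when it stops
        "--detach",
        "--name", name,
        "--network", network,  # assumption: outbound hosts are restricted here
        "--cap-drop", "ALL",
        "--security-opt", "no-new-privileges",
        # Assumption: the image serves VNC on 5900. Publish it to localhost only.
        "--publish", f"127.0.0.1:{vnc_port}:5900",
        image,
    ]


# Hypothetical image and network names.
cmd = desktop_command("plotdesk-desktop:latest", "plotdesk-restricted")
print(" ".join(cmd))
```

Your program would pass this list to subprocess.run from the host, which is also where the API key stays.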

Write the actions, and let the SDK run the loop

The Python and TypeScript SDKs include a beta class called the computer toolset. You subclass it and write one method for each action the task needs, and the class builds the toolset's entry in the request's tools list for you. In Python, it needs version 1.12.0 or later of the SDK.

Meridian implements three of the toolset's actions: screenshot, left_click, and type. Any action you don't implement is sent to the API as disabled.
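
A small sketch can show the idea that implementing a method is what turns an action on. ToolsetStandIn is a hypothetical substitute for the SDK class, and its action list is a subset of the toolset's actions. As in the SDK, each method takes a context and an input.

```python
from anthropic.tools.computer import BetaScreenshotResult


class ToolsetStandIn:
    """Hypothetical stand-in for the SDK's computer toolset class."""

    # An illustrative subset, not the full list of actions.
    ACTIONS = ("screenshot", "left_click", "type", "scroll", "key")

    def enabled(self):
        """Map each action to True only if the subclass defines a method for it."""
        return {name: callable(getattr(self, name, None)) for name in self.ACTIONS}


class PlotDeskTools(ToolsetStandIn):
    # The SDK's parameters, with placeholder bodies.
    def screenshot(self, context, input):
        return BetaScreenshotResult(data="<base64 png>")

    def left_click(self, context, input):
        pass

    def type(self, context, input):
        pass


states = PlotDeskTools().enabled()
disabled = [name for name, on in states.items() if not on]
print(disabled)  # ['scroll', 'key']
```

Leaving an action out narrows what Claude can ask for, with no extra configuration.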

Each method is one line that hands the work to backend, your own wrapper around whatever controls the desktop, such as a VNC client or xdotool. The minimal VNC example in Python and TypeScript is a good place to start, but it isn't meant for production.
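
As a rough sketch, an xdotool backend could look like this. It assumes the desktop runs in a Docker container with an X display at :1, with xdotool and ImageMagick's import command installed. The class, its method names, and the container name are hypothetical.

```python
import subprocess


class XdotoolBackend:
    """Hypothetical backend that drives an X desktop inside a container."""

    def __init__(self, container, display=":1", run=subprocess.run):
        self.container = container
        self.display = display  # assumption: the desktop is on display :1
        self.run = run  # replaceable, so the class can be tried without Docker

    def _exec(self, *args):
        # A list of arguments, not a shell string, so typed text can't run as a command.
        cmd = ["docker", "exec", "--env", f"DISPLAY={self.display}",
               self.container, *args]
        return self.run(cmd, check=True, capture_output=True).stdout

    def screenshot(self):
        # Assumption: ImageMagick is installed. Writes the root window as PNG to stdout.
        return self._exec("import", "-window", "root", "png:-")

    def left_click(self, x, y):
        # Move the pointer, then click button 1 (left).
        self._exec("xdotool", "mousemove", str(x), str(y), "click", "1")

    def type_text(self, text):
        # "--" keeps text that starts with a dash from being read as an option.
        self._exec("xdotool", "type", "--", text)


sent = []


def record(cmd, **kwargs):
    """Record the command instead of running it."""
    sent.append(cmd)
    return subprocess.CompletedProcess(cmd, 0, stdout=b"")


backend = XdotoolBackend("desktop-demo", run=record)  # hypothetical container name
backend.left_click(120, 80)
backend.type_text("MEG-2026-0142")
```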

Pass an instance of your class in tools, along with the prompt. Tool Runner, an SDK helper, runs the loop for you until Claude replies without a tool call.

As of October 2026, this toolset is available on the Claude API and on Claude Models on Google Cloud (Google managed). Amazon Bedrock, Microsoft Foundry, and Claude Platform on AWS have the earlier beta tool versions. Those take a different tools entry and a beta header, a request header that turns on a beta feature.
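
For a sense of the difference, here's a sketch of those two pieces for one earlier version, computer_20251124, used on a model such as Claude Opus 5. Some platforms may take the beta value somewhere other than a header, so check their docs. The function name and screen size are hypothetical.

```python
def earlier_computer_tool(width, height):
    """Return the beta header and tools entry for one earlier tool version."""
    headers = {"anthropic-beta": "computer-use-2025-11-24"}
    tools = [{
        "type": "computer_20251124",
        "name": "computer",
        "display_width_px": width,
        "display_height_px": height,
    }]
    return headers, tools


# Hypothetical screen size for the container's desktop.
headers, tools = earlier_computer_tool(1024, 768)
```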

Have a person approve clicks and typing

When you create the instance, pass a function called confirm. The SDK calls it before every action. If it returns True, the action runs. Anything else refuses the action, and Claude is told that a person turned it down.
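
The rule can be sketched as a strict check for True. The gate function and the refusal wording are hypothetical, for illustration, not the SDK's code.

```python
from types import SimpleNamespace

REFUSED = "A person turned this action down."  # hypothetical wording


def gate(confirm, context, perform):
    """Run perform only when confirm returns exactly True."""
    # confirm receives one context holding the action name (member) and its input.
    if confirm(context) is True:
        return perform()
    return REFUSED


# Try several return values against the same made-up click.
click = SimpleNamespace(member="left_click", input=SimpleNamespace(coordinate=[10, 20]))
results = [
    gate(lambda context, ans=ans: ans, click, lambda: "clicked")
    for ans in (True, False, None, "yes")
]
print(results.count("clicked"))  # 1
```

Under this reading, a confirm that forgets to return anything, or returns the operator's raw "yes", refuses the action.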

confirm sees the action and its input, but not the screen. A person watching the desktop can see what sits at the point Claude wants to click. So Meridian approves screenshots automatically and sends every click and every type action to its operator, the person watching the desktop.

Three names in Meridian's program come from its own code, not the SDK: backend, ask_operator, and TASK. backend controls the desktop, ask_operator shows the operator the action and returns their answer, and TASK holds the prompt.
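
This sketch shows roughly how those pieces fit together. It isn't Meridian's actual code. ToolsetStandIn replaces the SDK class, a scripted replay of the seven export actions replaces Claude and Tool Runner, and the coordinates and fake backend are hypothetical.

```python
from types import SimpleNamespace

from anthropic.tools.computer import BetaScreenshotResult

TASK = "Export today's PDF plot set for project MEG-2026-0142 from PlotDesk."


class FakeBackend:
    """Hypothetical backend that logs calls instead of driving a desktop."""

    def __init__(self):
        self.log = []

    def do(self, *step):
        self.log.append(step)
        return "<base64 png>"  # placeholder, used only by screenshot


backend = FakeBackend()
asked = []


def ask_operator(action, action_input):
    """Hypothetical operator prompt. This one records the request and approves it."""
    asked.append(action)
    return True


def confirm(context):
    # Screenshots pass automatically. Everything else goes to a person.
    if context.member == "screenshot":
        return True
    return ask_operator(context.member, context.input)


class ToolsetStandIn:
    """Hypothetical stand-in for the SDK's computer toolset class."""

    def __init__(self, confirm):
        self.confirm = confirm

    def handle(self, action, action_input):
        parsed = SimpleNamespace(**action_input)
        if self.confirm(SimpleNamespace(member=action, input=parsed)) is not True:
            return "A person turned this action down."
        return getattr(self, action)(None, parsed)  # None stands in for the call context


class PlotDeskTools(ToolsetStandIn):
    # One line per action, each handing the work to backend.
    def screenshot(self, context, input):
        return BetaScreenshotResult(data=backend.do("screenshot"))

    def left_click(self, context, input):
        backend.do("left_click", input.coordinate)

    def type(self, context, input):
        backend.do("type", input.text)


# The seven export actions, with made-up coordinates.
script = [
    ("screenshot", {}),
    ("left_click", {"coordinate": [210, 95]}),
    ("type", {"text": "MEG-2026-0142"}),
    ("left_click", {"coordinate": [420, 95]}),
    ("screenshot", {}),
    ("left_click", {"coordinate": [640, 40]}),
    ("screenshot", {}),
]

print(TASK)  # the real program would send this prompt along with the toolset
tools = PlotDeskTools(confirm=confirm)
for action, action_input in script:
    tools.handle(action, action_input)
print(len(backend.log), len(asked))  # 7 4
```

The operator answers four times, once for each of the three clicks and once for the typed project number.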

Decide when computer use fits

Every screenshot stays in the conversation and is sent again with each request, so each step costs more than the one before. When the software has an MCP server (a service that offers its functions to Claude as tools), an API, or a command line, use that instead. Computer use is for software that has none of these, like PlotDesk.
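
A back-of-the-envelope sketch shows how that growth adds up over Meridian's seven actions. The token counts are made-up round numbers, not measurements, and the sketch ignores prompt caching.

```python
def request_sizes(actions, base=500, per_screenshot=1500, per_other=50):
    """Estimate the input tokens of the request that follows each action."""
    # Assumption: all three token counts are hypothetical round numbers.
    size = base
    sizes = []
    for action in actions:
        # Each result is added to the conversation and never removed.
        size += per_screenshot if action == "screenshot" else per_other
        sizes.append(size)
    return sizes


export = ["screenshot", "left_click", "type", "left_click",
          "screenshot", "left_click", "screenshot"]
sizes = request_sizes(export)
print(sizes)       # [2000, 2050, 2100, 2150, 3650, 3700, 5200]
print(sum(sizes))  # 20850
```

The first screenshot is counted in all seven requests, which is why long sessions get expensive quickly.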

If the task stays inside web pages, the browser use tool is the closer fit. It reads and acts on the page itself and needs no full desktop.
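
The choice can be written down as a short rule of thumb. The function and its flags are hypothetical, and the sketch assumes a direct interface wins even when the task lives in web pages.

```python
def pick_interface(has_mcp=False, has_api=False, has_cli=False, web_only=False):
    """Hypothetical helper: choose the most direct way to reach the software."""
    if has_mcp or has_api or has_cli:
        return "direct interface"  # assumption: preferred over both screen-based tools
    if web_only:
        return "browser use"
    return "computer use"


print(pick_interface())  # computer use
```

PlotDesk is the case with every flag off.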

Key takeaways

  • Claude asks for actions, and your program carries them out.
  • The desktop runs in a dedicated container for each session.
  • You implement only the actions the task needs.
  • Meridian's confirm function sends every click and every type action to a person for approval.
  • Use a direct interface when one exists, and computer use when none does.