Claude Academy
Quiz 1 of 1 · Tool use with the Messages API
Course quiz
Quiz · 10 min

Reliable calls
    Creating tools that Claude picks
    Strict tool use: Stop rejecting your own calls

Parallel and streamed tool calls
    Parallel tool calling: Cut the latency
    Streaming tool calls: No more frozen spinners

Tools Anthropic provides
    Code execution: Claude runs the code it writes
    Web search: Answers from the sites you trust
    Computer use: Automate desktop software with no API

Costs of tool-heavy requests
    Cut the cost of tool-heavy workflows

Quiz and next steps
    Course quiz
    Start fixing your own tools
    Completion badge