Creating tools that Claude picks

When Claude picks the wrong tool, look first at the tool's definition. The video follows Meridian, a fictional engineering consultancy, as it rewrites its tool definitions and runs the same 30 test questions before and after the rewrite.

The demo in this video was recorded in September 2026. It ran on Claude Sonnet 5 (claude-sonnet-5). Results may differ on newer models.

Say your tool loop works, and then one of these happens:

  • Claude calls the wrong tool.
  • It makes three tool calls for one fact.
  • It passes 0142 where your code wants MEG-2026-0142.

Claude never receives the function that runs your tool. It sees only the definition you send and the results you return. So when Claude misuses a tool, look at the definition first.
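
That split can be seen in a minimal sketch of the code that handles a tool call. Only the tool_result block goes back to Claude; the function stays on your side. get_permit_status is one of Meridian's tools, but its parameter, its body, the data, and the run_tool helper are hypothetical.

```python
import json

# Hypothetical stand-in data, not Meridian's records.
PERMITS = {"MEG-2026-0142": "under review"}


def get_permit_status(project_id):
    """Hypothetical implementation. Claude never receives this code."""
    if project_id not in PERMITS:
        raise ValueError(f"No permit for {project_id}. Expected MEG-YYYY-NNNN.")
    return {"project_id": project_id, "permit": PERMITS[project_id]}


# Maps each tool name Claude can call to the function that runs it.
HANDLERS = {"get_permit_status": get_permit_status}


def run_tool(block):
    """Hypothetical helper: turn a tool_use block into a tool_result block."""
    result = {"type": "tool_result", "tool_use_id": block["id"]}
    try:
        output = HANDLERS[block["name"]](**block["input"])
        result["content"] = json.dumps(output)
    except ValueError as err:
        # The error text is all Claude learns about the failure.
        result["content"] = str(err)
        result["is_error"] = True
    return result


# A made-up call that passes a partial job number.
call = {
    "type": "tool_use",
    "id": "toolu_example",
    "name": "get_permit_status",
    "input": {"project_id": "0142"},
}
print(run_tool(call))
```

The function knows that 0142 is the wrong format, but Claude can only learn that from the definition or from the error text in the result.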

Meridian has an internal assistant for employees' questions about projects, permits, and billing. Rewriting its tool definitions raised its score from 14 to 26 correct out of 30 test questions, on the same model.

What Claude sees of your tool

A tool definition is a block of JSON that tells Claude a tool exists. You send it in the tools list of each request.
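
As a minimal sketch, this builds a request body with one definition in the tools list. It doesn't send anything. The name get_billing_summary is Meridian's, but its description and schema, the max_tokens value, and the build_request helper are assumptions.

```python
import json

# The description and schema here are hypothetical.
billing_tool = {
    "name": "get_billing_summary",
    "description": "Returns invoicing information for one Meridian project.",
    "input_schema": {
        "type": "object",
        "properties": {"project_id": {"type": "string"}},
        "required": ["project_id"],
    },
}


def build_request(question, tools):
    """Hypothetical helper: build the body of one request."""
    return {
        "model": "claude-sonnet-5",
        "max_tokens": 1024,  # assumed limit, pick your own
        "tools": tools,  # sent again with every request
        "messages": [{"role": "user", "content": question}],
    }


body = build_request("What have we invoiced on MEG-2026-0142?", [billing_tool])
print(json.dumps(body, indent=2))
```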

Here is the rewritten definition of Meridian's project tool. It has four parts.

```json
{
  "name": "lookup_project_status",
  "description": "Returns current facts about a single Meridian …",
  "input_schema": {
    "type": "object",
    "properties": {
      "project_id": {
        "type": "string",
        "description": "Full Meridian job number in the format MEG-YYYY-NNNN, e.g. MEG-2026-0142."
      },
      "fields": {
        "type": "array",
        "items": {
          "type": "string",
          "enum": ["phase", "status", "lead", "hours", "deadline", "site", "client"]
        },
        "description": "Which fields to return. Omit to return everything."
      }
    },
    "required": ["project_id"]
  },
  "input_examples": [
    {"project_id": "MEG-2026-0142", "fields": ["phase", "status"]},
    {"project_id": "MEG-2025-0417", "fields": ["lead", "hours"]},
    {"project_id": "MEG-2024-0233"}
  ]
}
```

  • name is the identifier Claude uses to call the tool.
  • description is plain text that you write and Claude reads. It's cut short here and shown in full in the next section.
  • input_schema lists the tool's parameters in JSON Schema, each with a name, a type, and its own description. required says which ones must be given.
  • input_examples is optional. It shows Claude what a good input looks like, such as a full job number. Each example must be valid against input_schema, or the API returns a 400 error.
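
Because an invalid example causes a 400 error, it can help to check your examples before you send them. This is a rough sketch with a hypothetical check function. It covers only the JSON Schema keywords Meridian's schema uses, and it is not the validator the API runs.

```python
# Only the types used in Meridian's schema.
JSON_TYPES = {"string": str, "array": list, "object": dict}


def check(value, schema, path="input"):
    """Hypothetical partial validator. Returns a list of problems."""
    if not isinstance(value, JSON_TYPES[schema["type"]]):
        return [f"{path}: expected {schema['type']}"]
    errors = []
    if "enum" in schema and value not in schema["enum"]:
        errors.append(f"{path}: {value} is not an allowed value")
    if schema["type"] == "array":
        for i, item in enumerate(value):
            errors += check(item, schema["items"], f"{path}[{i}]")
    if schema["type"] == "object":
        for name in schema.get("required", []):
            if name not in value:
                errors.append(f"{path}: missing {name}")
        # Check each declared parameter that the example supplies.
        for name, sub_schema in schema.get("properties", {}).items():
            if name in value:
                errors += check(value[name], sub_schema, f"{path}.{name}")
    return errors


# Meridian's schema, with the parameter descriptions left out.
input_schema = {
    "type": "object",
    "properties": {
        "project_id": {"type": "string"},
        "fields": {
            "type": "array",
            "items": {
                "type": "string",
                "enum": ["phase", "status", "lead", "hours",
                         "deadline", "site", "client"],
            },
        },
    },
    "required": ["project_id"],
}

print(check({"project_id": "MEG-2024-0233"}, input_schema))
# []
print(check({"fields": ["budget"]}, input_schema))
# ['input: missing project_id', 'input.fields[0]: budget is not an allowed value']
```

A project_id of 0142 still passes this check, because any string matches the type. The format reaches Claude through the descriptions and the examples.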

Claude decides whether to make a tool call by reading the user's request and each tool's description.

Write a detailed description

Of the four parts, the description has the most influence on whether Claude picks the tool and uses it correctly.

Aim for at least three to four sentences, more if the tool is complex. Cover four things:

  1. What the tool does
  2. When to use it, and when not to
  3. What each parameter means
  4. What it doesn't return

Here is Meridian's full description:

```text
Returns current facts about a single Meridian project: phase,
schedule status, project lead, hours budgeted and consumed,
deadline, site city, and client. Use this only when the user asks
about a specific project by name or job number; if only a partial
number is given (e.g. 'the 0142 job'), normalize it to the full
MEG-YYYY-NNNN format before calling. Pass the fields parameter to
fetch just the fields the question needs instead of the whole
record. This tool does not return permit or invoicing information.
Use get_permit_status or get_billing_summary for those.
```

[Figure: Meridian's tool description, with each stretch tinted by which of the four things it covers.]

Meridian's description covers all four things a good description needs.

Saying when to use the tool, and when not to, helps Claude avoid calling the wrong one. Meridian's description limits the tool to questions about one project. For permits and billing, it names the tools to use.
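
Some of these habits can be spot-checked with a short script. This sketch uses keyword heuristics, which are an assumption and only a rough proxy for reading the description yourself. The review_description helper and the thin description are hypothetical.

```python
import re


def review_description(text, sibling_tools):
    """Hypothetical heuristic check. Returns notes on what looks missing."""
    notes = []
    # Split where end punctuation is followed by a capital letter.
    sentences = re.split(r"(?<=[.!?])\s+(?=[A-Z])", text.strip())
    if len(sentences) < 3:
        notes.append("fewer than three sentences")
    if not re.search(r"\bwhen\b", text, re.IGNORECASE):
        notes.append("doesn't say when to use the tool")
    if not re.search(r"does not|doesn't", text, re.IGNORECASE):
        notes.append("doesn't say what it leaves out")
    # A description should point to the tools that handle nearby jobs.
    notes += [f"doesn't name {t}" for t in sibling_tools if t not in text]
    return notes


siblings = ["get_permit_status", "get_billing_summary"]

thin = "Gets project info."  # hypothetical one-line description
full = (
    "Returns current facts about a single Meridian project: phase, "
    "schedule status, project lead, hours budgeted and consumed, "
    "deadline, site city, and client. Use this only when the user asks "
    "about a specific project by name or job number; if only a partial "
    "number is given (e.g. 'the 0142 job'), normalize it to the full "
    "MEG-YYYY-NNNN format before calling. Pass the fields parameter to "
    "fetch just the fields the question needs instead of the whole "
    "record. This tool does not return permit or invoicing information. "
    "Use get_permit_status or get_billing_summary for those."
)

print(len(review_description(thin, siblings)))  # 5
print(review_description(full, siblings))  # []
```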

Combine overlapping tools into one

A good description can't help much when several tools do nearly the same job.

Meridian's first set had six thin tools, each with a one-line description. Four of them returned one project fact each. Those four overlapped, so Claude had to guess which ones a question needed.

The fix is to combine the four into one tool, lookup_project_status, with a fields parameter that says which facts to return. The other two, for permits and billing, do different jobs, so they stay. Six tools become three.
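
Here is one way the combined tool might look on your side, as a minimal sketch. The tool name, its parameters, and the field names come from Meridian's definition. The function body and every stored value are hypothetical.

```python
# Hypothetical record. The keys match the enum on the fields parameter.
PROJECTS = {
    "MEG-2026-0142": {
        "phase": "design",
        "status": "on schedule",
        "lead": "Example Lead",
        "hours": {"budgeted": 1000, "consumed": 400},
        "deadline": "2026-12-31",
        "site": "Example City",
        "client": "Example Client",
    }
}


def lookup_project_status(project_id, fields=None):
    """Hypothetical implementation of the combined tool."""
    record = PROJECTS[project_id]
    if fields is None:
        # Omitting fields returns everything.
        return dict(record)
    return {name: record[name] for name in fields}


# One call answers a question that needs two facts.
print(lookup_project_status("MEG-2026-0142", ["phase", "status"]))
# {'phase': 'design', 'status': 'on schedule'}
```

Claude no longer chooses among four similar tools. It chooses one tool and lists the fields it needs.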

Measure the change with an eval

An eval is a fixed set of test questions with known right answers, run against Claude and scored. It shows whether the new definitions are better.

Meridian's eval checks whether Claude calls the right tools. It has 30 questions an employee would ask, each labeled with the right tool calls. Meridian ran the 30 questions twice on claude-sonnet-5, once with each set of tools.

| Set of tools | Number of tools | Score |
|---|---|---|
| Thin | 6 | 14/30 (47%) |
| Consolidated | 3 | 26/30 (87%) |
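
A scorer for this kind of eval can be short. This sketch assumes a question passes only when Claude calls exactly the labeled tools, in any order; Meridian's scoring rule may differ. The questions, labels, responses, and helper names are hypothetical, and the responses stand in for real API output.

```python
def tools_called(content):
    """Return the names of the tool_use blocks in a response's content."""
    return [b["name"] for b in content if b["type"] == "tool_use"]


def score(cases, responses):
    """Count questions where the calls match the label exactly."""
    # Sorting ignores order but still fails extra or repeated calls.
    return sum(
        sorted(tools_called(responses[question])) == sorted(expected)
        for question, expected in cases
    )


def format_score(correct, total):
    """Format a score as a count and a rounded percentage."""
    return f"{correct}/{total} ({correct / total:.0%})"


def call(name):
    """Build a simplified, made-up tool_use block."""
    return {"type": "tool_use", "name": name}


# Hypothetical questions, each labeled with the right tool calls.
cases = [
    ("Who leads the 0142 job?", ["lookup_project_status"]),
    ("Is the 0142 permit approved?", ["get_permit_status"]),
    ("Hours used and amount billed on 0142?",
     ["lookup_project_status", "get_billing_summary"]),
]

# Hypothetical responses. The second one picks the wrong tool.
responses = {
    cases[0][0]: [call("lookup_project_status")],
    cases[1][0]: [call("lookup_project_status")],
    cases[2][0]: [call("get_billing_summary"), call("lookup_project_status")],
}

print(format_score(score(cases, responses), len(cases)))  # 2/3 (67%)
```

The questions stay the same across runs, but each set of tools needs its own labels, because the tool names differ.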

Fix only the part at fault

To fix one failure, find the part of the definition that's at fault, change only that part, and rerun your eval. With one change per run, you can tell whether that change moved the score.

| What Claude does wrong | Part to change | What to do |
|---|---|---|
| Calls the wrong tool, or more tools than the question needs | The description | Say what each tool does and when to use it. Combine tools that overlap. |
| Passes a value of the wrong type or format | The schema and the examples | Give the format in the parameter's own description. Add input_examples. |

The "Troubleshooting tool use" page lists more symptoms and fixes.
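
The wrong-format fix can be sketched as a small edit to a copy of the definition, plus a check on which parts changed. The starting definition and the changed_parts helper are hypothetical. The new parameter description and the examples' job numbers come from Meridian's definition.

```python
import copy

# Hypothetical starting point: Claude passes 0142 to this tool.
before = {
    "name": "lookup_project_status",
    "description": "Returns current facts about a single Meridian project.",
    "input_schema": {
        "type": "object",
        "properties": {
            "project_id": {"type": "string", "description": "Project ID."}
        },
        "required": ["project_id"],
    },
}

# Deep-copy so the original stays intact for comparison.
after = copy.deepcopy(before)
after["input_schema"]["properties"]["project_id"]["description"] = (
    "Full Meridian job number in the format MEG-YYYY-NNNN, e.g. MEG-2026-0142."
)
after["input_examples"] = [
    {"project_id": "MEG-2026-0142"},
    {"project_id": "MEG-2024-0233"},
]


def changed_parts(old, new):
    """Hypothetical helper: list the top-level parts that differ."""
    return sorted(k for k in old.keys() | new.keys() if old.get(k) != new.get(k))


print(changed_parts(before, after))  # ['input_examples', 'input_schema']
```

The name and the tool's description are untouched, so the next eval run tests only the schema and the examples.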

Key takeaways

  • Write descriptions of at least three to four sentences, and say when not to use the tool.
  • Combine overlapping tools into one tool with parameters.
  • Measure changes with an eval.
  • To fix one failure, change only the part at fault.