Cut the cost of tool-heavy workflows

Lesson 8 · 15 min

An agent that uses tools resends its whole conversation on every request. Programmatic tool calling and prompt caching each cut a different part of that cost.

The demo in this video was recorded in September 2026. It ran on Claude Sonnet 5 (claude-sonnet-5). Results may differ on newer models.

Each request carries the tool definitions, the system prompt, the question, and every tool call and result so far. Those are its input tokens, and each one is billed, so every tool call makes all later requests more expensive.

Programmatic tool calling cuts the tool results Claude reads. Prompt caching cuts the price of the part that repeats unchanged.

Meridian is a fictional engineering consultancy with 40 engineers. Its agent got one question: Which engineers were under 70% utilization in June 2026? The agent had two tools. list_employees returns the roster, and get_employee_hours returns one engineer's timesheet.

Answering that question took the agent 42 requests and 1,124,799 input tokens. The whole run cost $2.29 in tokens.
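
To see where those requests come from, here's a minimal sketch of a loop that makes one tool call per response. It isn't Meridian's code. classic_loop and run_tool are hypothetical names, client is assumed to be an Anthropic Python SDK client, and using disable_parallel_tool_use to get one call per response is an assumption.

```python
import json


def classic_loop(client, tools, question, run_tool):
    """Hypothetical helper: return the answer and each request's input tokens."""
    messages = [{"role": "user", "content": question}]
    counts = []
    while True:
        resp = client.messages.create(
            model="claude-sonnet-5", max_tokens=4096,
            tools=tools, messages=messages,
            # Assumption: this setting keeps Claude to one tool call per response.
            tool_choice={"type": "auto", "disable_parallel_tool_use": True},
        )
        counts.append(resp.usage.input_tokens)
        if resp.stop_reason != "tool_use":
            answer = "".join(b.text for b in resp.content if b.type == "text")
            return answer, counts
        call = next(b for b in resp.content if b.type == "tool_use")
        # Both messages stay in the list, so every later request sends them again.
        messages.append({"role": "assistant", "content": resp.content})
        messages.append({"role": "user", "content": [{
            "type": "tool_result",
            "tool_use_id": call.id,
            # run_tool is your own function: (name, input) -> JSON-serializable value.
            "content": json.dumps(run_tool(call.name, call.input)),
        }]})
```

One roster call plus 40 timesheet calls makes 41 tool calls. One more request for the final answer brings the count to 42.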

Measure the input tokens in each request

Print usage.input_tokens each time a response comes back, because those counts show you where the cost is.

```python
resp = client.messages.create(...)
print(resp.usage.input_tokens, "input tokens")
```

Meridian's agent runs a classic loop, where each response asks for one tool call. Here are two of its counts.

| Request | What it carries | Input tokens |
| --- | --- | --- |
| Request 1 | Tool definitions, system prompt, and question | 606 |
| Request 37 | The same, plus 36 earlier tool results | 47,905 |

Request 1 carries only what every request sends. Later requests add tool calls and their results. Compare the two counts to see which part grew.
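
Here's a rough version of that comparison, using the two counts from the table. It assumes every tool call and its result add about the same number of tokens, which is a simplification: the roster and the timesheets won't be the same size.

```python
FIRST_REQUEST = 606   # what every request sends
REQUEST_37 = 47_905   # the same, plus 36 earlier tool results
REQUESTS = 42

growth = REQUEST_37 - FIRST_REQUEST
share = growth / REQUEST_37
# Assumption: each tool call and its result add the same number of tokens.
per_call = growth / 36

# The request at index n (starting from 0) carries n earlier tool results.
estimate = sum(FIRST_REQUEST + n * per_call for n in range(REQUESTS))

print(f"{share:.1%} of request 37 is tool history")  # 98.7%
print(f"{per_call:,.0f} tokens per tool call")       # 1,314
print(f"{estimate:,.0f} tokens for the whole run")   # 1,156,686
```

The estimate lands within about 3% of the measured 1,124,799. Each result is billed again on every later request, so the total grows roughly with the square of the number of tool calls.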

Keep tool results out of what Claude reads

With programmatic tool calling, Claude writes a script that calls your tools, and the code execution tool runs it in a container. Only what the script prints reaches Claude. Meridian's 40 timesheets stay with the script, and Claude gets its short printout.
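
Here's a sketch of the kind of script Claude might write for this question. The two tool functions are local stand-ins so the example runs on its own. The employee_id field and the three timesheets are made up for illustration.

```python
import asyncio
import json

# Made-up placeholder data, not Meridian's timesheets.
SHEETS = {
    "e1": {"name": "Engineer A", "billable_hours": 131.0, "utilization": 0.82},
    "e2": {"name": "Engineer B", "billable_hours": 102.5, "utilization": 0.64},
    "e3": {"name": "Engineer C", "billable_hours": 88.0, "utilization": 0.55},
}


# Hypothetical stand-ins for the real tools; both return JSON text.
async def list_employees(args):
    return json.dumps(list(SHEETS))


async def get_employee_hours(args):
    return json.dumps(SHEETS[args["employee_id"]])


async def under_utilized(threshold=0.70):
    roster = json.loads(await list_employees({}))
    # The lookups don't depend on each other, so they can run concurrently.
    raw = await asyncio.gather(*(get_employee_hours({"employee_id": e}) for e in roster))
    sheets = [json.loads(r) for r in raw]
    return [s for s in sheets if s["utilization"] < threshold]


# Only these printed lines would reach Claude.
for sheet in asyncio.run(under_utilized()):
    print(f"{sheet['name']}: {sheet['utilization']:.0%}")
# Engineer B: 64%
# Engineer C: 55%
```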

Check your tools and your model first. As of October 2026, programmatic tool calling doesn't support tools marked strict: true. It also doesn't support disable_parallel_tool_use, the tool_choice setting that limits Claude to one tool call in each response. And you can't use tool_choice to force Claude to call a tool from the script.

Claude Haiku 4.5 doesn't support the feature. It's available on the Claude API, Claude Platform on AWS, and Microsoft Foundry deployments hosted on Anthropic.
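
You could turn those limits into a quick check before switching anything on. This is a minimal sketch that covers only the limits listed here. find_conflicts is a hypothetical helper, and matching Haiku 4.5 by the prefix claude-haiku-4-5 is an assumption about the model ID you pass.

```python
def find_conflicts(model, script_tools, tool_choice=None):
    """Hypothetical helper: list settings that clash with programmatic tool calling.

    script_tools holds the tool definitions you plan to let the script call.
    """
    conflicts = []
    choice = tool_choice or {}
    # Assumption: Haiku 4.5 model IDs start with this prefix.
    if model.startswith("claude-haiku-4-5"):
        conflicts.append("model doesn't support the feature")
    for tool in script_tools:
        if tool.get("strict"):
            conflicts.append(f"{tool['name']} is marked strict")
    if choice.get("disable_parallel_tool_use"):
        conflicts.append("disable_parallel_tool_use is set")
    names = {tool["name"] for tool in script_tools}
    if choice.get("type") == "tool" and choice.get("name") in names:
        conflicts.append(f"tool_choice forces {choice['name']}")
    return conflicts


print(find_conflicts("claude-sonnet-5", [{"name": "list_employees", "strict": True}]))
# ['list_employees is marked strict']
```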

Turning on programmatic tool calling takes four changes.

  1. Add the code execution tool to your tools list.
  2. Mark the tools the script may call. Give each one an allowed_callers field that names the code execution tool at version code_execution_20260120 or later.
  3. Send the container's ID back. Read it from each response that stops for a tool call, and send it with the request that returns your tool results.
  4. Describe each tool's result. Say in the description what shape it takes, because the script has to parse it. Here's Meridian's description for get_employee_hours.

Returns one engineer's hours for the month as JSON: {"name": str, "billable_hours": float, "utilization": float 0-1}
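
A full tool definition around that description might look like this sketch. The name and description come from the lesson. The input_schema is an assumption: employee_id and month are hypothetical parameters, not Meridian's.

```python
GET_EMPLOYEE_HOURS = {
    "name": "get_employee_hours",
    # The description spells out the result's shape so the script can parse it.
    "description": (
        "Returns one engineer's hours for the month as JSON: "
        '{"name": str, "billable_hours": float, "utilization": float 0-1}'
    ),
    # Hypothetical parameters, for illustration only.
    "input_schema": {
        "type": "object",
        "properties": {
            "employee_id": {"type": "string"},
            "month": {"type": "string", "description": "YYYY-MM"},
        },
        "required": ["employee_id", "month"],
    },
}
```

Stating the 0-1 range matters here. Without it, the script could compare utilization against 70 instead of 0.70.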

Here's Meridian's loop after these changes.

```python
import anthropic

client = anthropic.Anthropic()

CODE_EXECUTION = "code_execution_20260120"
TOOLS = [
    {"type": CODE_EXECUTION, "name": "code_execution"},
    # allowed_callers lets the script call these two tools.
    {**LIST_EMPLOYEES, "allowed_callers": [CODE_EXECUTION]},
    {**GET_EMPLOYEE_HOURS, "allowed_callers": [CODE_EXECUTION]},
]

messages = [{"role": "user", "content": QUESTION}]
container = None  # no container exists before the first response
while True:
    resp = client.messages.create(
        model="claude-sonnet-5", max_tokens=4096,
        tools=TOOLS, messages=messages, container=container,
    )
    print(resp.usage.input_tokens, "input tokens")
    if resp.stop_reason not in ("tool_use", "pause_turn"):
        break
    # Keep the container's ID so the next request resumes the same script.
    if resp.container is not None:
        container = resp.container.id
    messages.append({"role": "assistant", "content": resp.content})
    if resp.stop_reason == "tool_use":
        messages.append({"role": "user", "content": run_tools(resp)})
print("".join(b.text for b in resp.content if b.type == "text"))
```

  • LIST_EMPLOYEES and GET_EMPLOYEE_HOURS are Meridian's tool definitions, and QUESTION is the utilization question.
  • run_tools is your own function. It runs each tool call and returns the results.
  • On pause_turn, the loop sends the response back and continues.

When the script calls a tool, the response's stop_reason is "tool_use". Your code runs the tool, and the result goes to the script, not to Claude. The script can run tools in parallel, so one response can hold more than one tool call.
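
That means run_tools has to answer every tool call in the response, not just the first. Here's a minimal sketch. HANDLERS, the employee_id parameter, and the values the handlers return are hypothetical placeholders for your own lookups.

```python
import json

# Hypothetical handlers with made-up values; replace them with real lookups.
HANDLERS = {
    "list_employees": lambda: ["e1", "e2"],
    "get_employee_hours": lambda employee_id: {
        "name": employee_id, "billable_hours": 100.0, "utilization": 0.6,
    },
}


def run_tools(resp):
    """Return one tool_result block for each tool_use block in the response."""
    results = []
    for block in resp.content:
        if block.type != "tool_use":
            continue  # skip text and code execution blocks
        output = HANDLERS[block.name](**block.input)
        results.append({
            "type": "tool_result",
            "tool_use_id": block.id,        # pairs the result with its call
            "content": json.dumps(output),  # JSON text the script can parse
        })
    return results
```

All the results go back in a single user message, so a batch of parallel calls costs one request.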

Here's the same question answered both ways.

| Run | Requests | Tool calls | Input tokens | Token cost |
| --- | --- | --- | --- | --- |
| Classic loop | 42 | 41 | 1,124,799 | $2.29 |
| Programmatic tool calling | 3 | 41 | 28,486 | $0.0667 |

Both runs used the same question, the same tools, and claude-sonnet-5. Costs use prices as of September 2026, and code execution time is billed separately from tokens.

Programmatic tool calling fits lookups that don't depend on each other. It helps little when Claude has to reason over each result before it makes the next tool call.

Cache tool definitions that repeat

With prompt caching, the API stores the prefix of your request, the part up to a cache point you mark. Reading that prefix again costs far less.

A second Meridian agent has 14 tools, and their definitions come to 3,305 tokens that every request sends again.

Mark the cache point by putting cache_control on the last tool, and the whole list is cached. That takes one line:

```python
TOOLS[-1]["cache_control"] = {"type": "ephemeral"}
```

On Claude Sonnet 5, reading the prefix costs a tenth of the normal input price. Writing it costs 1.25 times the normal input price.

The cached prefix lasts five minutes by default, and each use renews it. For requests further apart, add "ttl": "1h" to cache_control to keep it for an hour. Writing a one-hour cache costs twice the normal input price.
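
If some agents need the longer lifetime and others don't, a small helper can set it in one place. This is a sketch, and with_cache is a hypothetical name.

```python
def with_cache(tools, one_hour=False):
    """Hypothetical helper: copy the tool list and mark the last tool as the cache point."""
    cache_control = {"type": "ephemeral"}  # five minutes by default
    if one_hour:
        cache_control["ttl"] = "1h"
    # Build a new last entry so the caller's list stays unchanged.
    return [*tools[:-1], {**tools[-1], "cache_control": cache_control}]


tools = [{"name": "list_employees"}, {"name": "get_employee_hours"}]  # trimmed definitions
print(with_cache(tools, one_hour=True)[-1]["cache_control"])
# {'type': 'ephemeral', 'ttl': '1h'}
```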

Meridian ran the same eight questions with the cache and without it. Its total input cost fell from $0.0554 to $0.0154.
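
You can roughly check that drop with the multipliers above. This sketch counts only the 3,305-token prefix, measured in tokens at the normal input price. It assumes one request per question, one cache write, and a cache hit on every request after that. prefix_cost is a hypothetical helper.

```python
READ = 0.1       # cache read, as a multiple of the normal input price
WRITE_5M = 1.25  # five-minute cache write
WRITE_1H = 2.0   # one-hour cache write


def prefix_cost(tokens, requests, write=None):
    """Hypothetical helper: cost of the prefix, in full-price token equivalents."""
    if write is None:
        return tokens * requests  # no cache: full price every time
    # Assumption: one write, then a hit on every later request.
    return tokens * (write + READ * (requests - 1))


print(f"{prefix_cost(3305, 8):,.0f}")            # 26,440
print(f"{prefix_cost(3305, 8, WRITE_5M):,.0f}")  # 6,445
```

The prefix drops to about 24% of its uncached cost. Meridian's total dropped to about 28%, which fits, since the questions after the cache point are still billed at full price. Under the same assumptions, a five-minute cache pays off on the second request and a one-hour cache on the third.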

With automatic caching, you put one cache_control field at the top level of the request, and the API places the cache point for you.
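
Here's a minimal sketch of that request shape. build_request is a hypothetical helper, and passing the result to client.messages.create assumes your SDK version accepts a top-level cache_control.

```python
def build_request(tools, messages):
    """Hypothetical helper: request fields for automatic caching."""
    return {
        "model": "claude-sonnet-5",
        "max_tokens": 4096,
        "tools": tools,  # no cache_control on any tool
        "messages": messages,
        # One top-level field; the API places the cache point.
        "cache_control": {"type": "ephemeral"},
    }


# Assumed usage: resp = client.messages.create(**build_request(TOOLS, messages))
```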

Watch for three things once caching is on:

  1. Change any tool definition and you lose the whole cache.
  2. On Sonnet 5, a cached prefix has to be at least 1,024 tokens. When it's shorter, nothing is cached and no error says so.
  3. With caching on, input_tokens leaves out the cached prefix, so a request's true total is input_tokens, cache_read_input_tokens, and cache_creation_input_tokens added together.
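
The same three usage fields can show all of these problems. This sketch adds them up and reports what the cache did. total_input_tokens and cache_status are hypothetical helpers, and the 150 uncached tokens in the sample are made up.

```python
from types import SimpleNamespace


def total_input_tokens(usage):
    """Hypothetical helper: uncached, cache-read, and cache-written tokens together."""
    # "or 0" guards against a cache field that comes back as None.
    return (usage.input_tokens
            + (usage.cache_read_input_tokens or 0)
            + (usage.cache_creation_input_tokens or 0))


def cache_status(usage):
    """Hypothetical helper: what the cache did for this request."""
    if usage.cache_read_input_tokens:
        return "hit"
    if usage.cache_creation_input_tokens:
        return "write"
    return "not cached"


# Stand-in for resp.usage; the 150 is a made-up value.
sample = SimpleNamespace(input_tokens=150, cache_read_input_tokens=3305,
                         cache_creation_input_tokens=0)
print(total_input_tokens(sample), cache_status(sample))  # 3455 hit
```

A "write" on every request suggests the tool definitions keep changing or the cache keeps expiring. A "not cached" result suggests the prefix is under the minimum length.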

Combine the features where they fit

Add them in this order.

  1. Start with caching. It takes one line.
  2. Test programmatic tool calling. Run some of your usual traffic with and without allowed_callers, then compare each run's billed input tokens.
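
The test in step 2 could be set up like this sketch. compare_variants and run_agent are hypothetical. run_agent stands for your own loop and is assumed to return the input token count of each request it made.

```python
def without_allowed_callers(tools):
    """Copy the tool list with allowed_callers removed from every tool."""
    return [{k: v for k, v in tool.items() if k != "allowed_callers"}
            for tool in tools]


def compare_variants(questions, tools, run_agent):
    """Hypothetical helper: total input tokens for each variant, same questions."""
    variants = {
        "with allowed_callers": tools,
        "without allowed_callers": without_allowed_callers(tools),
    }
    # Assumption: run_agent(question, tools) returns a list of per-request counts.
    return {
        name: sum(sum(run_agent(q, variant)) for q in questions)
        for name, variant in variants.items()
    }
```

Code execution time is billed separately, so add it before you pick a winner.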

For any request, find the part that holds most of the input tokens, then pick the feature that cuts it.

Key takeaways

  • Every request sends everything again, so you pay for old tool results over and over.
  • Print usage.input_tokens each time a response comes back, so you know which part of the request costs the most.
  • Start with caching. Add cache_control to the last tool in your list.
  • When your tool calls don't depend on each other, set up programmatic tool calling with the code execution tool and allowed_callers. Send the container's ID with every later request.