You can now look at a problem in a tool-using agent and pick the fix that suits it. Here's a quick look back at the course.
What you can do now
- Get tool calls right. Describe when Claude should call each tool and when it shouldn't, test the behavior with an eval, and turn on strict tool use.
- Shorten the wait and show what's happening. Run independent tool calls in parallel, and stream so users see which tool Claude chose while they wait.
- Use the tools Anthropic provides. Add code execution and web search, which run on Anthropic's side, and reserve computer use for software that Claude has no other way to reach.
- Spend less. Measure the input tokens in each request, cache your tool definitions, and use programmatic tool calling.
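
Several of these fixes fit in a few lines of code. Here's a minimal sketch that combines a when-to-call description, strict tool use, a cached tool definition, parallel tool calls, and an input token count. It makes no API call. The `get_order_status` tool, the helper functions, and the sample response are hypothetical, and it assumes the Messages API field names shown (`strict`, `cache_control`, `tool_use`, `tool_result`, and the `usage` keys), so check them against the current docs.

```python
from concurrent.futures import ThreadPoolExecutor

# Hypothetical tool; field names assume the Messages API tool format.
TOOLS = [
    {
        "name": "get_order_status",
        # Say when to call the tool and when not to.
        "description": (
            "Look up the shipping status of one order. Call this when the user "
            "gives an order ID. Do not call it for refund or billing questions."
        ),
        "strict": True,  # ask for inputs that match the schema
        "input_schema": {
            "type": "object",
            "properties": {"order_id": {"type": "string"}},
            "required": ["order_id"],
            "additionalProperties": False,
        },
        # Mark the last tool so the tool definitions can be cached.
        "cache_control": {"type": "ephemeral"},
    },
]


def get_order_status(order_id):
    # Hypothetical stand-in for a slow lookup in your own system.
    return f"Order {order_id}: shipped"


HANDLERS = {"get_order_status": get_order_status}


def run_one(call):
    """Run one tool_use block and wrap the outcome as a tool_result block."""
    result = {"type": "tool_result", "tool_use_id": call["id"]}
    try:
        result["content"] = HANDLERS[call["name"]](**call["input"])
    except Exception as exc:
        # Report the failure to Claude instead of dropping the other results.
        result["content"] = f"Tool failed: {exc!r}"
        result["is_error"] = True
    return result


def run_tool_calls(content):
    """Run independent calls concurrently; return them in one user message."""
    calls = [block for block in content if block["type"] == "tool_use"]
    with ThreadPoolExecutor() as pool:
        results = list(pool.map(run_one, calls))  # map keeps the call order
    return {"role": "user", "content": results}


def total_input_tokens(usage):
    """Add uncached, cache-write, and cache-read input tokens for one request."""
    keys = ("input_tokens", "cache_creation_input_tokens", "cache_read_input_tokens")
    return sum(usage.get(key) or 0 for key in keys)


# Hypothetical response content with two independent tool calls.
sample_content = [
    {"type": "text", "text": "Checking both orders."},
    {"type": "tool_use", "id": "call_1", "name": "get_order_status",
     "input": {"order_id": "A1"}},
    {"type": "tool_use", "id": "call_2", "name": "get_order_status",
     "input": {"order_id": "B2"}},
]
reply = run_tool_calls(sample_content)
print(reply)
```

Each result carries the `tool_use_id` of the call it answers, and all results go back in a single user message. Caching applies only once the cached prefix reaches a minimum length, so one short tool like this may be too small to cache.
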
Back to your own code
Open your own code, start with the problem that bothers you or your users most, and apply the fix from the lesson that covers it. The lessons stay here, so you can reopen any of them while you work.
Where to look next
| What you need | Where to find it |
|---|---|
| Help with a tool problem the lessons didn't cover | The Troubleshooting tool use page lists each symptom with its likely cause and fix. |
| Other tools Anthropic provides, beyond the three in this course | The Tool reference page lists them all. |
| Guides and code examples for building with tools | The Claude Cookbook link opens on its Tools category. |
| A way to connect Claude to outside services and data without defining and running every tool yourself | Introduction to Model Context Protocol is an Academy course where you build MCP servers and clients using the Python SDK. |