Parallel tool calling: Cut the latency

Lesson 3 · 10 min

Claude can ask for several tools in one response, and your code can run them at the same time. The video runs a job site check for Meridian, a fictional engineering consultancy. With one tool call at a time, the check takes 19.9 seconds. With parallel tool calls, it takes 10.8 seconds.

The demo in this video was recorded in September 2026. It ran on Claude Sonnet 5 (claude-sonnet-5). Results may differ on newer models.

Running tool calls one at a time makes your user wait for each one in turn.

When the tools that Claude wants don't depend on each other, it can ask for them all in one response. Claude does this by default, so your loop has to handle every tool call and send a result back for each one.
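
A rough latency model shows where the time goes. It's a simplification with assumed symbols: n independent tool calls, t_i seconds for tool call i, and a fixed m seconds for each model response. It also assumes that one at a time means one tool call per response.

$$
T_{\text{one at a time}} \approx (n + 1)\,m + \sum_{i=1}^{n} t_i
\qquad
T_{\text{parallel}} \approx 2m + \max_{1 \le i \le n} t_i
$$

With made-up values of n = 3, m = 2, and tool times of 3, 2, and 1 seconds, the first estimate is 4 × 2 + 6 = 14 seconds and the second is 2 × 2 + 3 = 7 seconds. Under this model, three parallel tool calls don't make the task three times faster, because you still wait for two model responses and the slowest tool.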

Three tool calls in one response

Parallel tool use means one response holds several tool_use blocks.

Meridian has a Python script that checks whether a job site is ready for fieldwork. The site check needs three lookups that don't depend on each other: the project's status, the weather at the site, and the state of the permit.

Here is Claude's response to Meridian's site check, with one tool_use block for each tool it wants.

json
{
  "role": "assistant",
  "stop_reason": "tool_use",
  "content": [
    {"type": "tool_use", "id": "toolu_01", "name": "get_project_status",
     "input": {"job_number": "MEG-2026-0142"}},
    {"type": "tool_use", "id": "toolu_02", "name": "get_site_weather",
     "input": {"site": "Riverside"}},
    {"type": "tool_use", "id": "toolu_03", "name": "get_permit_state",
     "input": {"permit_id": "P-88213"}}
  ]
}

The response's stop_reason is tool_use, and each tool call has its own id.
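
Claude can only call tools that the request lists. Here is a minimal sketch of definitions that would fit this response. The tool names and input names come from the JSON above. The descriptions, the string types, and the string_tool helper are assumptions, and Meridian's real definitions may differ.

```python
def string_tool(name: str, description: str, param: str) -> dict:
    """Hypothetical helper: define a tool with one required string input."""
    return {
        "name": name,
        "description": description,
        "input_schema": {
            "type": "object",
            "properties": {param: {"type": "string"}},
            "required": [param],
        },
    }


# Assumption: the descriptions are illustrative, not Meridian's own wording.
tools = [
    string_tool("get_project_status", "Look up a project's status.", "job_number"),
    string_tool("get_site_weather", "Look up the weather at a job site.", "site"),
    string_tool("get_permit_state", "Look up the state of a permit.", "permit_id"),
]
```

No tool's input comes from another tool's output, which is what lets Claude ask for all three at once.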

Run every tool call

A loop written for one tool call reads only the first tool_use block and sends back one result. The other two tool calls never get theirs, so the API rejects the request. To avoid that, collect every tool_use block in the response.

python
# Keep every tool_use block and skip other block types, such as text.
calls = [b for b in resp.content if b.type == "tool_use"]
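
This small sketch shows what a first-block-only loop leaves behind. It needs no API key, because SimpleNamespace objects stand in for the response's blocks. The text block and the unanswered helper are hypothetical.

```python
from types import SimpleNamespace as Block

# Assumption: stand-ins for a real response's content blocks.
content = [
    Block(type="text", text="Checking the site now."),
    Block(type="tool_use", id="toolu_01", name="get_project_status"),
    Block(type="tool_use", id="toolu_02", name="get_site_weather"),
    Block(type="tool_use", id="toolu_03", name="get_permit_state"),
]


def unanswered(blocks, answered_ids):
    """Hypothetical helper: list the ids of tool calls with no result yet."""
    return [b.id for b in blocks if b.type == "tool_use" and b.id not in answered_ids]


calls = [b for b in content if b.type == "tool_use"]

# Answering only the first tool call leaves two without a result.
print(unanswered(content, {calls[0].id}))  # ['toolu_02', 'toolu_03']
# Answering every tool call leaves none.
print(unanswered(content, {c.id for c in calls}))  # []
```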

Next, run those tool calls at the same time. Each lookup spends most of its time waiting on another system. Give each one its own thread, and the three waits overlap instead of adding up.

python
from concurrent.futures import ThreadPoolExecutor

with ThreadPoolExecutor() as pool:
    results = list(pool.map(run_tool, calls))  # results keep the order of calls

run_tool runs one tool call and returns its result. The next two sections build it.
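
You can see the overlap without any real lookups. In this sketch, time.sleep stands in for waiting on another system. The wait times and the helper names are made up for illustration and aren't measurements from the demo.

```python
import time
from concurrent.futures import ThreadPoolExecutor

# Assumption: made-up wait times, in seconds.
WAITS = {"get_project_status": 0.3, "get_site_weather": 0.2, "get_permit_state": 0.1}


def lookup(name: str) -> str:
    """Hypothetical lookup that only waits, then returns its own name."""
    time.sleep(WAITS[name])
    return name


start = time.perf_counter()
sequential = [lookup(name) for name in WAITS]  # the waits add up
sequential_time = time.perf_counter() - start

start = time.perf_counter()
with ThreadPoolExecutor() as pool:
    parallel = list(pool.map(lookup, WAITS))  # the waits overlap
parallel_time = time.perf_counter() - start

print(f"one at a time: {sequential_time:.1f}s, in parallel: {parallel_time:.1f}s")
```

The first run should take about the sum of the waits, and the second about the longest one. Both lists come out in the same order, because pool.map returns results in input order even when a later call finishes first.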

Running tool calls at the same time is usually safe when they only read data and don't depend on each other, like Meridian's lookups. When tools change data or must run in a set order, running them one after another is usually safer, because threads can finish in any order.
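
One way to make that choice in code is to keep a set of tools you know are read-only. This is a sketch, not part of Meridian's script. READ_ONLY, run_all, and the renew_permit tool are all hypothetical.

```python
from concurrent.futures import ThreadPoolExecutor
from types import SimpleNamespace as Call

# Assumption: these three tools only read data and don't depend on each other.
READ_ONLY = {"get_project_status", "get_site_weather", "get_permit_state"}


def run_all(calls, run_tool):
    """Hypothetical helper: use threads only when every call is read-only."""
    if all(call.name in READ_ONLY for call in calls):
        with ThreadPoolExecutor() as pool:
            return list(pool.map(run_tool, calls))
    # At least one call may change data, so run them in the order requested.
    return [run_tool(call) for call in calls]


# renew_permit is a hypothetical tool that changes data.
mixed = [Call(name="renew_permit"), Call(name="get_permit_state")]
print(run_all(mixed, lambda call: call.name))  # ['renew_permit', 'get_permit_state']
```

A tool that isn't in the set runs in order, so a new tool stays on the cautious path until you add it.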

Send every result back in one message

Once the three tool calls have run, Claude is waiting for their results. Each result goes back in a tool_result block, and its tool_use_id holds the id of the tool call it answers.

python
# The content field is filled in once the tool has run.
result = {"type": "tool_result", "tool_use_id": call.id}

Every tool_use block gets one tool_result, and they all go in the next user message.

python
messages.append({"role": "assistant", "content": resp.content})
messages.append({"role": "user", "content": results})

Figure: One user message with all three results keeps Claude calling tools in parallel. A band at the top shows Claude's one response with three tool calls: toolu_01 get_project_status, toolu_02 get_site_weather, and toolu_03 get_permit_state. Below, the left panel, marked with a check, shows one user message holding all three tool results. The right panel, marked with a cross, shows three user messages holding one result each.

If your loop sends each result in its own message instead, the conversation reads as if Claude had asked for one tool at a time. That is a common reason Claude makes fewer parallel tool calls.
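
A small helper can enforce both rules: one result for each tool call, and one user message for all of them. This is a minimal sketch that treats content blocks as plain dicts. The append_turn name and the result text are assumptions.

```python
def append_turn(messages, assistant_content, results):
    """Hypothetical helper: add Claude's response and all of its results."""
    wanted = [b["id"] for b in assistant_content if b["type"] == "tool_use"]
    answered = [r["tool_use_id"] for r in results]
    # Comparing sorted lists catches missing, extra, and duplicate results.
    if sorted(wanted) != sorted(answered):
        raise ValueError(f"expected results for {wanted}, got {answered}")
    messages.append({"role": "assistant", "content": assistant_content})
    messages.append({"role": "user", "content": results})  # one message, all results


# Assumption: shortened blocks and placeholder result text.
ids = ["toolu_01", "toolu_02", "toolu_03"]
content = [{"type": "tool_use", "id": i} for i in ids]
results = [{"type": "tool_result", "tool_use_id": i, "content": "ok"} for i in ids]

messages = []
append_turn(messages, content, results)
print([m["role"] for m in messages])  # ['assistant', 'user']
```

Checking before you append means a mismatch fails in your own code, before any request is sent.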

Return an error result for a bad tool call

Running three tool calls at once means one can fail while the other two succeed. If your code raises an exception and nothing catches it, your loop stops, and the two good results are lost with it.

So send the failure back as a result. It's an ordinary tool_result with the error message as its content, plus is_error: true. The message should say what went wrong and what Claude should try next.

python
try:
    result["content"] = HANDLERS[call.name](**call.input)
except Exception as exc:
    result["content"] = f"{call.name} failed: {exc}"
    result["is_error"] = True

HANDLERS is a dict from tool names to the Python functions that do each tool's work. Each function returns a string, because a tool_result's content is a string or a list of content blocks.
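
Here is one way run_tool could look as a whole, with one lookup failing on purpose. It's a sketch: the handler bodies, their return values, the timeout, and the hint in the error message are made up, and SimpleNamespace stands in for tool_use blocks.

```python
from concurrent.futures import ThreadPoolExecutor
from types import SimpleNamespace as Call


def get_site_weather(site: str) -> str:
    # Assumption: a simulated outage, to exercise the error path.
    raise TimeoutError("weather service did not respond")


# Assumption: placeholder handlers that return made-up strings.
HANDLERS = {
    "get_project_status": lambda job_number: f"{job_number}: active",
    "get_site_weather": get_site_weather,
    "get_permit_state": lambda permit_id: f"{permit_id}: approved",
}


def run_tool(call) -> dict:
    """Run one tool call and return a tool_result, even when the tool fails."""
    result = {"type": "tool_result", "tool_use_id": call.id}
    try:
        result["content"] = HANDLERS[call.name](**call.input)
    except Exception as exc:
        result["content"] = f"{call.name} failed: {exc}. Try again or continue without it."
        result["is_error"] = True
    return result


calls = [
    Call(id="toolu_01", name="get_project_status", input={"job_number": "MEG-2026-0142"}),
    Call(id="toolu_02", name="get_site_weather", input={"site": "Riverside"}),
    Call(id="toolu_03", name="get_permit_state", input={"permit_id": "P-88213"}),
]

with ThreadPoolExecutor() as pool:
    results = list(pool.map(run_tool, calls))

print([r.get("is_error", False) for r in results])  # [False, True, False]
```

All three tool calls get a result, so the two good lookups still reach Claude.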

Put the loop together

The snippets above fit together into Meridian's loop. By the time the loop starts, the script has already set up client, tools, prompt, and HANDLERS.
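
Here is a minimal sketch of such a loop, not Meridian's exact code. It assumes client is an Anthropic Python SDK client and uses the model from the demo. The run_loop name, the max_tokens value, the max_turns limit, and the hint in the error message are assumptions.

```python
from concurrent.futures import ThreadPoolExecutor


def run_loop(client, tools, prompt, handlers, max_turns=10):
    """Hypothetical loop: run tool calls until Claude stops asking for tools."""

    def run_tool(call):
        result = {"type": "tool_result", "tool_use_id": call.id}
        try:
            result["content"] = handlers[call.name](**call.input)
        except Exception as exc:
            # Assumption: example wording for the hint to Claude.
            result["content"] = f"{call.name} failed: {exc}. Check the inputs and try again."
            result["is_error"] = True
        return result

    messages = [{"role": "user", "content": prompt}]
    for _ in range(max_turns):  # assumption: a cap so the loop always ends
        resp = client.messages.create(
            model="claude-sonnet-5",
            max_tokens=1024,  # assumption: an illustrative limit
            tools=tools,
            messages=messages,
        )
        if resp.stop_reason != "tool_use":
            # Claude asked for no more tools, so return the text it wrote.
            return "".join(b.text for b in resp.content if b.type == "text")

        # Run every tool call in the response at the same time.
        calls = [b for b in resp.content if b.type == "tool_use"]
        with ThreadPoolExecutor() as pool:
            results = list(pool.map(run_tool, calls))

        # Send all the results back in one user message.
        messages.append({"role": "assistant", "content": resp.content})
        messages.append({"role": "user", "content": results})

    raise RuntimeError(f"no final answer after {max_turns} turns")
```

The script would call it as run_loop(client, tools, prompt, HANDLERS). Passing client in as an argument also lets you test the loop with a fake client.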

Key takeaways

  • Run every tool call in a response, and run them at the same time when they don't depend on each other.
  • Send back one tool_result for each tool call, and put them all in one user message.
  • Don't send each result in its own message, because that reduces parallel tool use.
  • Send a failure back as a result with is_error: true, so one bad tool call doesn't stop the loop.