Streaming tool calls: No more frozen spinners

Lesson 4 · 8 min

A streamed tool call arrives with the tool's name first and its input in pieces, so the screen can say what is happening. The video shows two versions of the screen at Meridian, a fictional engineering consultancy, side by side: one without streaming and one with it. The demo is simulated and runs at one-third speed.

This video was recorded in September 2026, and its code uses Claude Sonnet 5 (claude-sonnet-5). Your results may differ on newer models.

Say your user watches a spinner for eight seconds. That happens because your tool loop sends each request, waits, and gets back a finished response.

In that time Claude picks a tool and writes its input, your code runs the tool, and Claude writes the answer. Your code sees each response only once it is finished, so your UI has nothing to show while Claude writes.
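
To see where the wait comes from, here is a minimal sketch of a tool loop without streaming. It assumes client is an anthropic.Anthropic() instance. The name run_tool_loop, the handlers dict, and the max_tokens value are placeholders for this example.

```python
import json


def run_tool_loop(client, messages, tools, handlers):
    """Call Claude until it stops asking for tools, then return the last response.

    handlers is a hypothetical dict that maps each tool's name to a Python function.
    """
    while True:
        # This call returns only when the whole response is finished.
        response = client.messages.create(
            model="claude-sonnet-5",
            max_tokens=1024,  # assumption: pick a limit that suits your app
            tools=tools,
            messages=messages,
        )
        if response.stop_reason != "tool_use":
            return response

        # Keep Claude's turn, run each requested tool, and send the results back.
        messages.append({"role": "assistant", "content": response.content})
        results = []
        for block in response.content:
            if block.type == "tool_use":
                output = handlers[block.name](**block.input)
                results.append({
                    "type": "tool_result",
                    "tool_use_id": block.id,
                    "content": json.dumps(output),
                })
        messages.append({"role": "user", "content": results})
```

A question that needs one tool goes through the create call twice, once for the tool call and once for the answer, and your code learns nothing new until each call returns.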

Meridian has this problem today. Its support agent is written in Python and answers employees' questions about projects. When an employee asks "What's the status of the pump station job?" the screen says "thinking..." until the answer comes.

Streaming changes what that employee sees. With streaming, your code gets the response piece by piece, before it is finished. So Meridian's screen can say "Looking up project..." as soon as Claude picks the tool.

What a streamed tool call looks like

Where your tool loop sends its request, replace client.messages.create(...) with client.messages.stream(...), opened in a with block. The response then arrives as a series of server-sent events, small JSON messages that each have a type.
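
A quick way to get a feel for these events is to print each one's type as it arrives. This is a minimal sketch, assuming client is an anthropic.Anthropic() instance; list_event_types is a name made up for this example.

```python
def list_event_types(client, **request):
    """Hypothetical helper: print and collect the type of each streamed event."""
    seen = []
    # The with block opens the stream and closes it when you are done.
    with client.messages.stream(**request) as stream:
        for event in stream:
            print(event.type)
            seen.append(event.type)
    return seen
```

Pass it the same arguments you would pass to client.messages.create(...). You may see event types this lesson does not cover, so check event.type before you read an event's other fields.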

A response is made of content blocks, or blocks for short, with one block for each stretch of Claude's text and one for each tool call. A tool call's block has the type tool_use. Current models can also add thinking blocks, which this lesson's code ignores.
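
As a rough illustration, the sketch below sorts a response's blocks by type. It uses plain dicts in place of SDK objects, and both split_blocks and the sentence in the text block are invented for this example.

```python
def split_blocks(content):
    """Hypothetical helper: return the text pieces and the tool_use blocks."""
    texts, tool_calls = [], []
    for block in content:
        if block["type"] == "text":
            texts.append(block["text"])
        elif block["type"] == "tool_use":
            tool_calls.append(block)
        # Any other type, such as thinking, is skipped.
    return texts, tool_calls


content = [
    {"type": "text", "text": "Let me check that project."},  # invented sample text
    {"type": "tool_use", "id": "toolu_01", "name": "lookup_project_status",
     "input": {"project_id": "MEG-2026-0142"}},
]
texts, tool_calls = split_blocks(content)
print(tool_calls[0]["name"])  # prints lookup_project_status
```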

Picture a friend reading you a phone number over the phone. First they tell you whose number it is: "Here's the plumber's number." Then they read it out a few digits at a time, stopping wherever they like. Finally they say "That's it."

A tool call's block arrives the way the phone number did. One event opens it, one or more events fill it, and one event closes it. Here are the events of Meridian's tool call.

{"type": "content_block_start", "index": 0,
 "content_block": {"type": "tool_use", "id": "toolu_01",
                   "name": "lookup_project_status", "input": {}}}
{"type": "content_block_delta", "index": 0,
 "delta": {"type": "input_json_delta", "partial_json": "{\"project_"}}
{"type": "content_block_delta", "index": 0,
 "delta": {"type": "input_json_delta", "partial_json": "id\": \"MEG-2"}}
{"type": "content_block_delta", "index": 0,
 "delta": {"type": "input_json_delta", "partial_json": "026-0142\"}"}}
{"type": "content_block_stop", "index": 0}
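
No single partial_json piece above is valid JSON, because the pieces break mid-key and mid-value. This small sketch joins them and parses the result once the block closes. The name assemble_tool_calls is made up for this example, and the events are written as plain dicts.

```python
import json


def assemble_tool_calls(events):
    """Hypothetical helper: rebuild (name, input) pairs from raw stream events."""
    open_calls = {}  # block index -> (tool name, list of JSON pieces)
    finished = []
    for event in events:
        kind = event["type"]
        if kind == "content_block_start":
            block = event["content_block"]
            if block["type"] == "tool_use":
                open_calls[event["index"]] = (block["name"], [])
        elif kind == "content_block_delta":
            if event["delta"]["type"] == "input_json_delta":
                open_calls[event["index"]][1].append(event["delta"]["partial_json"])
        elif kind == "content_block_stop" and event["index"] in open_calls:
            name, pieces = open_calls.pop(event["index"])
            # Parse only now; fall back to {} if no input text arrived.
            finished.append((name, json.loads("".join(pieces) or "{}")))
    return finished


def delta(piece):
    """Build one input_json_delta event for block 0."""
    return {"type": "content_block_delta", "index": 0,
            "delta": {"type": "input_json_delta", "partial_json": piece}}


events = [
    {"type": "content_block_start", "index": 0,
     "content_block": {"type": "tool_use", "id": "toolu_01",
                       "name": "lookup_project_status", "input": {}}},
    delta('{"project_'),
    delta('id": "MEG-2'),
    delta('026-0142"}'),
    {"type": "content_block_stop", "index": 0},
]
print(assemble_tool_calls(events))
# prints [('lookup_project_status', {'project_id': 'MEG-2026-0142'})]
```

The pieces are grouped by index so that each block in a response collects only its own input.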

Show the chosen tool as soon as its block opens

The tool's name is in content_block_start, the block's first event. When that event arrives, your code can update the status line, the one line of text your UI shows while your user waits.

Meridian keeps a small dict, STATUS, that maps each tool's name to words for the user, so lookup_project_status becomes "Looking up project..." on the screen.
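
One way to write that lookup is sketched here. The name status_for and the "Working..." fallback text are assumptions, and SimpleNamespace stands in for an SDK event object.

```python
from types import SimpleNamespace

STATUS = {"lookup_project_status": "Looking up project..."}


def status_for(event):
    """Hypothetical helper: return a status line for a tool call's first event, else None."""
    if event.type != "content_block_start":
        return None
    if event.content_block.type != "tool_use":
        return None
    # Assumption: generic wording for any tool missing from STATUS.
    return STATUS.get(event.content_block.name, "Working...")


# A stand-in for the event the SDK would give you.
start = SimpleNamespace(
    type="content_block_start",
    content_block=SimpleNamespace(type="tool_use", name="lookup_project_status"),
)
print(status_for(start))  # prints Looking up project...
```

The fallback keeps a raw tool name off the screen when someone adds a tool and forgets to update STATUS.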

Put the streaming request together

When the stream ends, call stream.get_final_message() to get the finished response, the same kind of object that client.messages.create(...) returns. So the rest of your tool loop stays as it was.

In Meridian's streaming request, on_status is a function you write that shows a string as the status line.
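
The code below is a minimal sketch of such a request, not Meridian's exact code. It assumes client is an anthropic.Anthropic() instance. The name stream_with_status, the max_tokens value, and the "Working..." fallback text are placeholders.

```python
STATUS = {"lookup_project_status": "Looking up project..."}


def stream_with_status(client, messages, tools, on_status):
    """Hypothetical wrapper: stream one request and report each tool as it is chosen."""
    with client.messages.stream(
        model="claude-sonnet-5",
        max_tokens=1024,  # assumption: pick a limit that suits your app
        tools=tools,
        messages=messages,
    ) as stream:
        for event in stream:
            # The tool's name arrives in the first event of its block.
            if (event.type == "content_block_start"
                    and event.content_block.type == "tool_use"):
                # Assumption: generic wording for any tool missing from STATUS.
                on_status(STATUS.get(event.content_block.name, "Working..."))
        # The finished response, with each tool's input already assembled.
        return stream.get_final_message()
```

In your tool loop, the request line becomes response = stream_with_status(client, messages, tools, on_status). For a quick check in the terminal, pass print as on_status.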

Key takeaways

  • A streamed tool call arrives with the tool's name first, then its input in pieces.
  • As soon as content_block_start arrives, show the chosen tool in words your user understands.
  • stream.get_final_message() returns the finished response, so the rest of your tool loop doesn't change.