Strict tool use: Stop rejecting your own calls

Lesson 2 · 10 min

When your backend rejects a tool call that Claude itself produced, strict tool use is the fix. The video turns it on for one tool at Meridian, a fictional engineering consultancy, and runs the same 100 requests with it off and on.

The demo in this video was recorded in September 2026. It ran on Claude Haiku 4.5 (claude-haiku-4-5). Results may differ on newer models.

Claude usually follows a tool's input_schema, but nothing enforces it by default. So your backend sometimes rejects a tool call Claude made, because the call's input has a problem like one of these:

  • The string "2" instead of the integer 2
  • A missing required field

Strict tool use fixes this. One flag, strict: true, makes the input Claude writes match your schema.

At Meridian, an assistant uses the queue_stamp_request tool to queue drawing sets for a licensed engineer's stamp. Meridian's validator is the code that checks every tool call. With strict off, it rejects 79 of 100 requests. With strict on and the schema generated from the validator, it rejects none.
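
To make those rejections concrete, here is a minimal sketch of a validator that catches both problems listed above. It isn't Meridian's code. The field names come from Meridian's tool definition, while the find_problems function and the drawing set ID are hypothetical.

```python
# Hypothetical validator: each required field and the Python type it must have.
EXPECTED_TYPES = {"drawing_set_id": str, "revision": int}


def find_problems(tool_input: dict) -> list[str]:
    """Return one message for each missing or wrongly typed field."""
    problems = []
    for field, kind in EXPECTED_TYPES.items():
        if field not in tool_input:
            problems.append(f"missing required field: {field}")
        # An exact type check, so the string "2" is not accepted as an integer.
        elif type(tool_input[field]) is not kind:
            problems.append(f"{field} must be {kind.__name__}")
    return problems


# "DS-104" is a made-up drawing set ID.
print(find_problems({"drawing_set_id": "DS-104", "revision": "2"}))
# ['revision must be int']
print(find_problems({"revision": 2}))
# ['missing required field: drawing_set_id']
```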

How strict tool use works

With strict: true, the API first compiles your JSON Schema into a grammar. A grammar is a set of rules that says which tokens may come next at each point in the input. Then, each time Claude picks the next token of the tool call, it can pick only a token that the grammar allows. This is called grammar-constrained sampling.

For example, suppose the schema says revision is an integer and Claude has written up to "revision":. Without strict, any of five candidates could come next: 3, "3", three, 3.0, or null. With strict: true, only 3 can be picked, because the grammar rules out the other four.

With strict: true, only tokens your schema allows can be picked, so an integer field gets an integer.
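
The toy sketch below shows the idea for that one position: drop the candidates the grammar forbids, then sample from what is left. It isn't the API's implementation. A regular expression stands in for the compiled grammar, each candidate is treated as a single token, and the weights and function names are made up.

```python
import random
import re

# Hypothetical stand-in for the grammar rule that applies after "revision":
INTEGER_RULE = re.compile(r"-?(0|[1-9][0-9]*)")

# Made-up weights for the five candidate tokens.
candidates = {"3": 0.60, '"3"': 0.25, "three": 0.05, "3.0": 0.05, "null": 0.05}


def allowed(weights: dict[str, float]) -> dict[str, float]:
    """Keep only the tokens that the rule accepts at this position."""
    return {tok: w for tok, w in weights.items() if INTEGER_RULE.fullmatch(tok)}


def pick_token(weights: dict[str, float], strict: bool, rng: random.Random) -> str:
    """Sample one token, from the filtered pool when strict is on."""
    pool = allowed(weights) if strict else weights
    # choices() treats weights as relative, so they don't need to sum to 1.
    return rng.choices(list(pool), weights=list(pool.values()), k=1)[0]


print(allowed(candidates))  # {'3': 0.6}
print(pick_token(candidates, strict=True, rng=random.Random()))  # 3
```

The filter runs before the pick, so a forbidden token is never written.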

Here is a shortened version of Meridian's tool definition. Strict depends on two of its lines: the flag itself and a setting the flag requires.

```json
{
  "name": "queue_stamp_request",
  "description": "Queues a drawing set for a professional engineer's stamp.",
  "strict": true,
  "input_schema": {
    "type": "object",
    "properties": {
      "drawing_set_id": {"type": "string"},
      "revision": {"type": "integer"}
    },
    "required": ["drawing_set_id", "revision"],
    "additionalProperties": false
  }
}
```

  • "strict": true is the flag. It sits at the top level, beside name, description, and input_schema, outside the schema.
  • "additionalProperties": false is the setting. It means the input can't carry a field the schema doesn't name, and strict requires it on every object.
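
"Every object" includes nested ones, which are easy to miss. This minimal sketch lists the objects in a schema that lack the setting. The open_objects helper and the nested site field are hypothetical, and the sketch looks for nested objects under properties, items, anyOf, allOf, $defs, and definitions.

```python
def open_objects(schema: dict, path: str = "$") -> list[str]:
    """Hypothetical helper: paths of objects without additionalProperties: false."""
    found = []
    if schema.get("type") == "object" and schema.get("additionalProperties") is not False:
        found.append(path)
    # Check the schemas nested under these keywords.
    for name, child in schema.get("properties", {}).items():
        found += open_objects(child, f"{path}.{name}")
    if isinstance(schema.get("items"), dict):
        found += open_objects(schema["items"], f"{path}[]")
    for keyword in ("anyOf", "allOf"):
        for index, child in enumerate(schema.get(keyword, [])):
            found += open_objects(child, f"{path}.{keyword}[{index}]")
    for keyword in ("$defs", "definitions"):
        for name, child in schema.get(keyword, {}).items():
            found += open_objects(child, f"{path}.{keyword}.{name}")
    return found


schema = {
    "type": "object",
    "properties": {
        "drawing_set_id": {"type": "string"},
        # Made-up nested object that is missing the setting.
        "site": {"type": "object", "properties": {"city": {"type": "string"}}},
    },
    "additionalProperties": False,
}

print(open_objects(schema))  # ['$.site']
```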

Build the schema from your validator

Strict tool use makes the input Claude writes match your schema, so the schema must say what your validator says. When you write the schema by hand, the two drift apart. A tool call can then match the schema and still be rejected. At Meridian, a handwritten schema made the license number a plain string with no pattern. So "PE 46196" passed the schema and failed the validator, which requires PE- and five digits.
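
A small sketch of that drift, using the license number above. Both helper functions are hypothetical, and matches_schema checks only the type and pattern keywords of a string schema.

```python
import re

handwritten = {"type": "string"}  # No pattern, so any string passes.
with_pattern = {"type": "string", "pattern": r"^PE-\d{5}$"}


def matches_schema(value: object, schema: dict) -> bool:
    """Hypothetical check that covers only string type and pattern."""
    if not isinstance(value, str):
        return False
    pattern = schema.get("pattern")
    return pattern is None or re.search(pattern, value) is not None


def validator_accepts(value: str) -> bool:
    """Hypothetical validator rule: PE- followed by five digits."""
    return re.fullmatch(r"PE-\d{5}", value) is not None


print(matches_schema("PE 46196", handwritten))   # True
print(validator_accepts("PE 46196"))             # False
print(matches_schema("PE 46196", with_pattern))  # False
```

Strict can only enforce the rules the schema contains, so the handwritten schema lets the bad value through even with the flag on.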

Write the rules once, in your validator, and generate the schema from it. In Python the validator is usually a Pydantic class. In TypeScript it's usually written with Zod.

Below are Meridian's Pydantic class, StampRequest, and the code that uses it, followed by the schema that StampRequest.model_json_schema() returns. Each # ... stands for code not shown, and the schema is trimmed to the license number.

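```python
from pydantic import BaseModel, Field


class StampRequest(BaseModel):
    model_config = {"extra": "forbid"}  # Reject fields the class doesn't name.
    # ...
    pe_license_number: str | None = Field(pattern=r"^PE-\d{5}$")
    # ...


stamp_tool = {
    # ...
    "input_schema": StampRequest.model_json_schema(),  # Generated from the class.
    "strict": True,
}

# call is the tool call in Claude's response.
stamp_request = StampRequest.model_validate(call.input)
```
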
```json
{
  "additionalProperties": false,
  "properties": {
    "pe_license_number": {
      "anyOf": [
        {"pattern": "^PE-\\d{5}$", "type": "string"},
        {"type": "null"}
      ],
      "title": "Pe License Number"
    }
  }
}
```

  • "extra": "forbid" becomes "additionalProperties": false, the setting strict requires.
  • str | None becomes anyOf, so the license number is a string with that pattern, or null.
  • model_validate() checks call.input, the input Claude wrote, against the same class.

Compare the runs with strict off and on

Meridian's test sends 100 plain-language stamp requests to Claude Haiku 4.5 with the queue_stamp_request tool, and StampRequest validates every tool call. The same 100 requests run twice, first with a handwritten schema and strict off, then with the generated schema and strict on.
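
You can run the same kind of comparison on your own tool. This is a minimal sketch, not Meridian's test code. It assumes client is an Anthropic Python SDK client and that validate raises ValueError on bad input. The run_requests name, the outcome labels, and the max_tokens value are hypothetical.

```python
from collections import Counter
from typing import Any, Callable


def run_requests(
    client: Any,
    tool: dict,
    requests: list[str],
    validate: Callable[[dict], object],
) -> Counter:
    """Hypothetical harness: send each request and tally the validator's verdicts."""
    outcomes: Counter = Counter()
    for text in requests:
        response = client.messages.create(
            model="claude-haiku-4-5",
            max_tokens=1024,  # Assumed to be enough for one tool call.
            tools=[tool],
            messages=[{"role": "user", "content": text}],
        )
        calls = [block for block in response.content if block.type == "tool_use"]
        if not calls:
            # Claude answered without calling the tool, so there is nothing to validate.
            outcomes["no_call"] += 1
        for call in calls:
            try:
                validate(call.input)
            except ValueError:  # Pydantic v2's ValidationError is a ValueError.
                outcomes["rejected"] += 1
            else:
                outcomes["accepted"] += 1
    return outcomes
```

Call it twice with the same requests and StampRequest.model_validate as the validator, changing only the tool definition between runs.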

The validator rejects 79 requests in the first run and none in the second. The generated schema's pattern says what license format is allowed, and strict makes Claude keep to it.

Strict controls the input's shape but can't supply a fact the request never gave. Of the 100 requests, 28 never mention a license. The generated schema allows null for the license number, and all 28 came back null.
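
A null license is valid input, so your code still has to decide what to do with it. One possible approach, sketched below, holds those requests until someone supplies the number. The lesson doesn't say how Meridian handles them, so the split_by_license helper and the sample values are hypothetical.

```python
def split_by_license(inputs: list[dict]) -> tuple[list[dict], list[dict]]:
    """Hypothetical policy: queue licensed requests and hold the rest."""
    ready, held = [], []
    for tool_input in inputs:
        # JSON null arrives as None, meaning the request never gave a license.
        if tool_input["pe_license_number"] is None:
            held.append(tool_input)
        else:
            ready.append(tool_input)
    return ready, held


# Made-up inputs that already passed validation.
ready, held = split_by_license([
    {"drawing_set_id": "DS-104", "pe_license_number": "PE-46196"},
    {"drawing_set_id": "DS-105", "pe_license_number": None},
])
print(len(ready), len(held))  # 1 1
```

Allowing null matters here. If the field were required and not nullable, the only valid input would be a string in the PE- format, even when the request gave no number.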

Limits of strict tool use

Six things to know, as of October 2026:

  1. Keep protected health information (PHI) out. Compiled schemas don't get the same PHI protections as prompts and responses, so leave PHI out of property names, enum values, const values, and pattern expressions.
  2. Bounds aren't supported. A request whose schema uses minimum, maximum, minLength, or maxLength returns a 400 error. Check bounds in a validator function, such as Pydantic's @field_validator, and state them in the field's description.
  3. Limits add up across tools. One request can hold at most 20 strict tools. Across those tools, it can hold at most 24 optional parameters. It can also hold at most 16 parameters that use anyOf or a type array, which is what a nullable field like str | None generates.
  4. Input can still fail to match the schema. This happens after a refusal, when a response is cut off at max_tokens, or when an enum or const string comes back in different capitalization.
  5. Some models reject a forced tool call. Setting tool_choice to any or tool forces a tool call. That returns a 400 error on Claude Opus 5.5, Claude Sonnet 5.5, Claude Fable 5.1, and Claude Mythos 5.1. On those models, leave tool_choice on auto, its default.
  6. Programmatic tool calling can't use strict tools. In programmatic tool calling, Claude writes code that calls your tools. Lesson 8 covers it.

Key takeaways

  • strict: true makes tool input match your schema, except after a refusal or a cut-off response, or when an enum or const string changes case.
  • Generate the schema from your validator, such as a Pydantic class.
  • Keep bounds out of the schema, and count tools, optional parameters, and nullable parameters across the whole request.
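
The last takeaway can be turned into a check you run before sending a request. This is a rough sketch using the limits listed in this lesson. Both helpers are hypothetical, and the sketch counts only each tool's top-level parameters.

```python
from collections.abc import Iterator

BOUND_KEYWORDS = {"minimum", "maximum", "minLength", "maxLength"}


def subschemas(schema: dict) -> Iterator[dict]:
    """Yield the schema and those nested under properties, $defs, anyOf, or items."""
    yield schema
    children = [
        *schema.get("properties", {}).values(),
        *schema.get("$defs", {}).values(),
        *schema.get("anyOf", []),
    ]
    if isinstance(schema.get("items"), dict):
        children.append(schema["items"])
    for child in children:
        yield from subschemas(child)


def preflight(tools: list[dict]) -> list[str]:
    """Hypothetical check of bounds and request-wide counts for strict tools."""
    strict_tools = [tool for tool in tools if tool.get("strict")]
    problems, optional, unions = [], 0, 0
    for tool in strict_tools:
        schema = tool["input_schema"]
        for node in subschemas(schema):
            for keyword in sorted(BOUND_KEYWORDS & node.keys()):
                problems.append(f"{tool['name']} uses {keyword}")
        # Count the tool's top-level parameters.
        props = schema.get("properties", {})
        optional += len(props.keys() - set(schema.get("required", [])))
        unions += sum(
            "anyOf" in prop or isinstance(prop.get("type"), list)
            for prop in props.values()
        )
    for label, count, limit in [
        ("strict tools", len(strict_tools), 20),
        ("optional parameters", optional, 24),
        ("anyOf or type-array parameters", unions, 16),
    ]:
        if count > limit:
            problems.append(f"{count} {label}, limit is {limit}")
    return problems


# Made-up tool whose schema carries an unsupported bound.
tool = {
    "name": "queue_stamp_request",
    "strict": True,
    "input_schema": {
        "type": "object",
        "properties": {"revision": {"type": "integer", "minimum": 1}},
        "required": ["revision"],
        "additionalProperties": False,
    },
}
print(preflight([tool]))  # ['queue_stamp_request uses minimum']
```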