Web search: Answers from the sites you trust

Lesson 6 · 7 min

The web search tool lets Claude search the web while it works on your request. Dynamic filtering keeps only the relevant parts of the search results, so you use fewer tokens on search-heavy requests. The example in this lesson is Meridian, a fictional engineering consultancy that cites engineering standards in its proposals.

The demo in this video was recorded in September 2026. It ran on Claude Sonnet 5 (claude-sonnet-5). Results may differ on newer models.

Claude answers from what it learned in training, so it doesn't know about anything newer than that, or anything that was never in it. When a question needs those facts, someone has to look them up, and that legwork falls to you.

With the web search tool, Claude does that legwork itself, searching the web while it works on your request and answering from what it finds.

One of Meridian's proposals cites four Canadian engineering standards by clause, and Meridian carries professional liability if any reference is wrong. So before the proposal goes out, Meridian wants each reference checked against official sources.

Add the tool to your request

Web search is a server tool. It runs on Anthropic's infrastructure, so you don't write a handler for it or send back a tool_result.

Adding it takes one entry in your tools list. The entry's type picks the version of the tool, and Meridian sets it to web_search_20260209. The entry's name is always web_search. The tool reference lists the current versions, so copy the type value from there.
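
Here is a minimal sketch of a request body with that entry. The type, name, and model come from this lesson. The max_tokens value and the user message are placeholders chosen for illustration.

```python
import json

# One entry in tools turns on the server tool. There is no handler to write.
web_search_tool = {
    "type": "web_search_20260209",  # tool version, copied from the tool reference
    "name": "web_search",           # always this name
}

request_body = {
    "model": "claude-sonnet-5",
    "max_tokens": 4096,  # assumption: any limit large enough for the answer
    "tools": [web_search_tool],
    "messages": [
        # Placeholder prompt, not Meridian's actual question.
        {"role": "user", "content": "Check this standards reference."}
    ],
}

print(json.dumps(request_body, indent=2))
```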

On Claude 4.6 and later models, web_search_20260209 and later versions use dynamic filtering by default. Claude runs code that filters the search results, so only relevant content reaches the context window.

Claude usually does all its searching during one request. Your code sends that request and gets back the finished answer.

The API can pause a long-running turn and return a stop_reason of pause_turn. When it does, add the response's content to your messages as an assistant message and send the request again with the same tools. Claude continues from where it paused.
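
One way to handle pause_turn is a small loop, sketched here on plain dictionaries. The run_turn helper, the send callable, and the five-request cap are hypothetical, and the two replies are made-up stand-ins for real responses. The sketch assumes each continuation returns only new content blocks.

```python
def run_turn(send, request, max_requests=5):
    """Hypothetical helper: resend until the turn is no longer paused."""
    blocks = []
    messages = list(request["messages"])
    for _ in range(max_requests):  # assumption: cap to avoid looping forever
        # Same model and tools every time; only messages changes.
        response = send({**request, "messages": messages})
        blocks.extend(response["content"])  # assumes only new blocks come back
        if response["stop_reason"] != "pause_turn":
            return blocks
        # Hand back everything produced so far as one assistant message.
        messages = request["messages"] + [
            {"role": "assistant", "content": list(blocks)}
        ]
    raise RuntimeError("turn still paused after max_requests requests")


# Made-up replies standing in for the API: one pause, then a finished turn.
replies = iter([
    {"stop_reason": "pause_turn", "content": [{"type": "text", "text": "Checking. "}]},
    {"stop_reason": "end_turn", "content": [{"type": "text", "text": "Done."}]},
])
request = {
    "tools": [{"type": "web_search_20260209", "name": "web_search"}],
    "messages": [{"role": "user", "content": "Check these references."}],
}
blocks = run_turn(lambda body: next(replies), request)
print(len(blocks))  # → 2
```

Keeping the blocks from every round matters because text and search results from before the pause are part of the final answer.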

Each search is billed on top of what you pay for tokens. Not every cloud platform offers web search.
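
To track that extra cost, you can count searches separately from tokens. This sketch assumes the response's usage object reports searches under server_tool_use.web_search_requests, so confirm the field in the tool reference. The summarize_usage helper is hypothetical and the numbers are made up.

```python
def summarize_usage(responses):
    """Hypothetical helper: total tokens and searches across responses."""
    totals = {"input_tokens": 0, "output_tokens": 0, "searches": 0}
    for response in responses:
        usage = response["usage"]
        totals["input_tokens"] += usage["input_tokens"]
        totals["output_tokens"] += usage["output_tokens"]
        # Assumption: this key may be missing or null when no search ran.
        server_use = usage.get("server_tool_use") or {}
        totals["searches"] += server_use.get("web_search_requests", 0)
    return totals


# Made-up usage figures for a paused response and its continuation.
responses = [
    {"usage": {"input_tokens": 100, "output_tokens": 20,
               "server_tool_use": {"web_search_requests": 3}}},
    {"usage": {"input_tokens": 50, "output_tokens": 10}},
]
print(summarize_usage(responses))
# → {'input_tokens': 150, 'output_tokens': 30, 'searches': 3}
```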

Name the sites Claude may use

So far, nothing in the request limits which sites Claude can search, and that's a problem for Meridian. The open web is full of forum posts and reseller sites, but Meridian can stand behind only official sources.

So you tell the search where it may look. allowed_domains is another field in the tool's entry, and it limits search results to the sites you name. Meridian names four sites. Two belong to the bodies that publish these standards and certify to them, csagroup.org and cwbgroup.org. Two belong to governments, ontario.ca and canada.ca.

allowed_domains takes a list. Write each item as a bare domain, with no https:// prefix. Each domain you list includes its subdomains.
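
This sketch shows the tool entry with Meridian's four sites. The filtering itself happens on Anthropic's side. The is_allowed helper is hypothetical and only mirrors the domain-plus-subdomains rule locally, and the sample URLs are illustrative.

```python
from urllib.parse import urlparse

web_search_tool = {
    "type": "web_search_20260209",
    "name": "web_search",
    # Bare domains, no https:// prefix.
    "allowed_domains": ["csagroup.org", "cwbgroup.org", "ontario.ca", "canada.ca"],
}


def is_allowed(url, domains):
    """Hypothetical local check: the host is a listed domain or a subdomain of one."""
    host = urlparse(url).hostname or ""
    # The leading dot stops notcanada.ca from matching canada.ca.
    return any(host == d or host.endswith("." + d) for d in domains)


domains = web_search_tool["allowed_domains"]
print(is_allowed("https://www.canada.ca/", domains))  # → True
print(is_allowed("https://notcanada.ca/", domains))   # → False
```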

Read the answer and its sources

Claude's answer can arrive in several text blocks, with the searches in between. So join every text block to get the whole answer.
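
A minimal sketch of that join, assuming the response's content is a list of dictionaries. The join_text helper is hypothetical, and the sample blocks are made up and trimmed to the fields the code reads.

```python
def join_text(content):
    """Hypothetical helper: concatenate text blocks and skip everything else."""
    return "".join(block["text"] for block in content if block["type"] == "text")


# Made-up, trimmed content: text blocks with a search in between.
content = [
    {"type": "text", "text": "I'll check the first reference. "},
    {"type": "server_tool_use", "name": "web_search"},
    {"type": "web_search_tool_result", "content": []},
    {"type": "text", "text": "It checks out."},
]
print(join_text(content))  # → I'll check the first reference. It checks out.
```

Joining with an empty string avoids adding breaks when a text block ends partway through a sentence.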

Each search also adds a web_search_tool_result block to the response. It holds the list of results the search returned, and each result has a title and a url.
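
Collecting those sources might look like this sketch. It assumes the results sit in the block's content field and that a failed search puts an error object there instead of a list. The list_sources helper is hypothetical, and the titles and URLs are placeholders.

```python
def list_sources(content):
    """Hypothetical helper: return {url: title} for every search result."""
    sources = {}
    for block in content:
        if block["type"] != "web_search_tool_result":
            continue
        results = block["content"]
        # Assumption: a failed search returns an error object, not a list.
        if not isinstance(results, list):
            continue
        for result in results:
            # Keying on url drops pages returned by more than one search.
            sources.setdefault(result["url"], result["title"])
    return sources


# Placeholder results, trimmed to the fields the code reads.
content = [
    {"type": "web_search_tool_result",
     "content": [{"title": "Page A", "url": "https://example.com/a"}]},
    {"type": "text", "text": "Partial answer."},
    {"type": "web_search_tool_result",
     "content": [{"title": "Page A", "url": "https://example.com/a"},
                 {"title": "Page B", "url": "https://example.com/b"}]},
]
for url, title in list_sources(content).items():
    print(f"{title}: {url}")
```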

Of Meridian's four references, Claude found that two check out, a third checks out except for its subclause number, and the fourth is wrong.

Put the program together

Meridian's program puts these steps together. In the program, excerpt holds the passage from the proposal, and QUESTION holds Meridian's question.
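
This is a sketch of how such a program could look, not Meridian's original code. It calls the Messages API over HTTP with only the standard library. The function names, max_tokens value, request cap, and the contents of excerpt and QUESTION are placeholders. It assumes your key is in ANTHROPIC_API_KEY, that no extra headers are needed, and that each continuation returns only new content blocks.

```python
import json
import os
import urllib.request

# Placeholders: substitute the real passage and question.
excerpt = "Paste the proposal passage here."
QUESTION = "Check each standards reference in this passage against official sources."

WEB_SEARCH = {
    "type": "web_search_20260209",
    "name": "web_search",
    "allowed_domains": ["csagroup.org", "cwbgroup.org", "ontario.ca", "canada.ca"],
}


def post_messages(body):
    """Hypothetical helper: send one request and return the parsed response."""
    request = urllib.request.Request(
        "https://api.anthropic.com/v1/messages",
        data=json.dumps(body).encode("utf-8"),
        headers={
            "x-api-key": os.environ["ANTHROPIC_API_KEY"],
            "anthropic-version": "2026-10-21",
            "content-type": "application/json",
        },
    )
    with urllib.request.urlopen(request, timeout=600) as reply:
        return json.load(reply)


def check_references(send, passage, question, max_requests=5):
    """Hypothetical helper: return the joined answer and {url: title} sources."""
    user = {"role": "user", "content": f"{question}\n\n{passage}"}
    messages, blocks = [user], []
    for _ in range(max_requests):
        response = send({
            "model": "claude-sonnet-5",
            "max_tokens": 4096,  # assumption
            "tools": [WEB_SEARCH],
            "messages": messages,
        })
        blocks.extend(response["content"])  # assumes only new blocks come back
        if response["stop_reason"] != "pause_turn":
            break
        # Paused: resend with the content so far as an assistant message.
        messages = [user, {"role": "assistant", "content": list(blocks)}]
    else:
        raise RuntimeError("turn still paused after max_requests requests")

    answer = "".join(b["text"] for b in blocks if b["type"] == "text")
    sources = {
        result["url"]: result["title"]
        for b in blocks
        # Assumption: failed searches carry an error object, not a list.
        if b["type"] == "web_search_tool_result" and isinstance(b["content"], list)
        for result in b["content"]
    }
    return answer, sources


# Runs only when an API key is available.
if __name__ == "__main__" and os.environ.get("ANTHROPIC_API_KEY"):
    answer, sources = check_references(post_messages, excerpt, QUESTION)
    print(answer)
    for url, title in sources.items():
        print(f"{title}: {url}")
```

Passing the send function in as an argument lets you test the parsing with canned responses before paying for any searches.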

Key takeaways

  • Web search is a server tool, so you add one entry to tools and don't write a handler. Claude usually does all its searching during one request.
  • allowed_domains limits search results to the sites you name.
  • On Claude 4.6 and later models, dynamic filtering is on by default in web_search_20260209 and later versions, so only relevant content reaches the context window.